---
title: Claude Models on Google Cloud
url: https://platform.claude.com/docs/en/build-with-claude/claude-models-on-google-cloud/overview
description: Compare Claude Models on Google Cloud (Anthropic managed) and Claude Models on Google Cloud (Google managed), and find out which one you use.
---

You can use Claude through your Google Cloud project in two ways:

* **[Claude Models on Google Cloud (Anthropic managed)](https://platform.claude.com/docs/en/build-with-claude/claude-models-on-google-cloud/anthropic-managed):** Anthropic operates the [Claude API](https://platform.claude.com/docs/en/api/overview).
* **[Claude Models on Google Cloud (Google managed)](https://platform.claude.com/docs/en/build-with-claude/claude-models-on-google-cloud/google-managed):** Google operates Claude models as part of Google Cloud’s Agent Platform.

## How the two Google Cloud offerings differ

The following table compares the two offerings by API surface, request format, location, setup, billing, and rate limits.

| Aspect | [Claude Models on Google Cloud (Anthropic managed)](https://platform.claude.com/docs/en/build-with-claude/claude-models-on-google-cloud/anthropic-managed) | [Claude Models on Google Cloud (Google managed)](https://platform.claude.com/docs/en/build-with-claude/claude-models-on-google-cloud/google-managed) |
| ----- | ----- | ----- |
| **API surface** | Claude API endpoints<br />`/v1/{endpoint}` | Agent Platform prediction endpoints |
| **Request format** | Same as the Claude API<br />`model` in the request body<br />`anthropic-version` header | `model` in the URL<br />`anthropic_version` in the request body |
| **Streaming** | `"stream": true` in the request body | A separate `:streamRawPredict` endpoint |
| **Location** | `global`<br />See [Project, location, and workspace resolution](https://platform.claude.com/docs/en/build-with-claude/claude-models-on-google-cloud/anthropic-managed#project-location-and-workspace-resolution). | A global, multi-region, or regional endpoint<br />See [Global, multi-region, and regional endpoints](https://platform.claude.com/docs/en/build-with-claude/claude-models-on-google-cloud/google-managed#global-multi-region-and-regional-endpoints). |
| **Model IDs for models earlier than Claude 4.6** | The Claude API ID<br />Example: `claude-haiku-4-5-20251001` | The Claude API ID, with `@` in place of the hyphen before the snapshot date<br />Example: `claude-haiku-4-5@20251001`<br />See [Model IDs and versioning](https://platform.claude.com/docs/en/about-claude/models/model-ids-and-versions). |
| **Services to enable on your project** | See [Set up your account](https://platform.claude.com/docs/en/build-with-claude/claude-models-on-google-cloud/anthropic-managed#set-up-your-account). | The Agent Platform API<br />`aiplatform.googleapis.com` |
| **Anthropic organization** | A new Anthropic organization for your project | None |
| **Billing** | Google Cloud Marketplace | Google Cloud, as Agent Platform usage |
| **Rate limits** | Managed by Anthropic | Managed by Google Cloud |
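
The API surface, request format, and streaming rows can be sketched as two small request builders. This is a minimal sketch, not a complete client: it builds only the end of each URL, omits credentials, and sends nothing. The function names are hypothetical.

```python
def anthropic_managed_request(model: str, params: dict) -> dict:
    """Hypothetical helper: same shape as the Claude API."""
    return {
        "url_suffix": "/invoke/v1/messages",
        "headers": {"anthropic-version": "2026-10-21"},
        # The model goes in the body, and so does "stream" if params sets it.
        "body": {"model": model, **params},
    }


def google_managed_request(model: str, params: dict) -> dict:
    """Hypothetical helper: model in the URL, version in the body."""
    # Streaming requests use a separate endpoint.
    method = "streamRawPredict" if params.get("stream") else "rawPredict"
    return {
        "url_suffix": f"/publishers/anthropic/models/{model}:{method}",
        "headers": {},
        "body": {"anthropic_version": "vertex-2023-10-16", **params},
    }


params = {
    "max_tokens": 256,
    "stream": True,
    "messages": [{"role": "user", "content": "Hello"}],
}
anthropic_req = anthropic_managed_request("claude-haiku-4-5-20251001", params)
google_req = google_managed_request("claude-haiku-4-5@20251001", params)

print(anthropic_req["url_suffix"])  # /invoke/v1/messages
print(google_req["url_suffix"])
# /publishers/anthropic/models/claude-haiku-4-5@20251001:streamRawPredict
```

In this sketch the message parameters are the same for both calls. Only the placement of the model, the version, and the streaming choice changes.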

## Feature support

Each offering’s page has a section on feature support:

* [Feature support for Claude Models on Google Cloud (Anthropic managed)](https://platform.claude.com/docs/en/build-with-claude/claude-models-on-google-cloud/anthropic-managed#feature-support)
* [Feature support for Claude Models on Google Cloud (Google managed)](https://platform.claude.com/docs/en/build-with-claude/claude-models-on-google-cloud/google-managed#feature-support)

To check a single feature, find its page in the [Features overview](https://platform.claude.com/docs/en/build-with-claude/overview) and read its **Availability** section, which names each offering that supports the feature.

## What both offerings share

* **Credentials:** Both offerings use Google Cloud credentials, including Application Default Credentials. You grant access to each offering separately, through its own IAM roles.

  * [Credentials for Claude Models on Google Cloud (Anthropic managed)](https://platform.claude.com/docs/en/build-with-claude/claude-models-on-google-cloud/anthropic-managed#authentication)
  * [Credentials for Claude Models on Google Cloud (Google managed)](https://platform.claude.com/docs/en/build-with-claude/claude-models-on-google-cloud/google-managed#before-making-api-calls)

* **Billing:** Charges for both offerings appear on your Google Cloud bill.

  * [Billing for Claude Models on Google Cloud (Anthropic managed)](https://platform.claude.com/docs/en/build-with-claude/claude-models-on-google-cloud/anthropic-managed#billing)
  * [Billing for Claude Models on Google Cloud (Google managed)](https://platform.claude.com/docs/en/build-with-claude/claude-models-on-google-cloud/google-managed#billing)

* **Model IDs:** Claude 4.6 and later models use their Claude API IDs on both offerings. See [Model IDs and versioning](https://platform.claude.com/docs/en/about-claude/models/model-ids-and-versions).

* **SDKs:** Both offerings use the Anthropic SDK for your language, but each offering has its own client. For the client names, see [Which offering are you using?](https://platform.claude.com/docs/en/build-with-claude/claude-models-on-google-cloud/overview#which-offering-are-you-using). To install the SDK, see the section for your offering.

  * [SDK for Claude Models on Google Cloud (Anthropic managed)](https://platform.claude.com/docs/en/build-with-claude/claude-models-on-google-cloud/anthropic-managed#install-an-sdk)
  * [SDK for Claude Models on Google Cloud (Google managed)](https://platform.claude.com/docs/en/build-with-claude/claude-models-on-google-cloud/google-managed#install-an-sdk-for-accessing-vertex-ai)
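
Model IDs are shared only for Claude 4.6 and later, so code that targets both offerings may need to convert earlier IDs. The following is a minimal sketch of that rule. It assumes that IDs earlier than Claude 4.6 end in an eight-digit snapshot date and that later IDs have no date suffix. The function name is hypothetical, and `claude-opus-4-6` is used only as an example of an undated ID.

```python
import re


def to_google_managed_id(claude_api_id: str) -> str:
    """Hypothetical helper: map a Claude API ID to its Google managed form."""
    # Assumption: only models earlier than Claude 4.6 end in -YYYYMMDD.
    # Replace the hyphen before that date with "@"; leave other IDs unchanged.
    return re.sub(r"-(\d{8})$", r"@\1", claude_api_id)


print(to_google_managed_id("claude-haiku-4-5-20251001"))  # claude-haiku-4-5@20251001
print(to_google_managed_id("claude-opus-4-6"))  # claude-opus-4-6
```

The Anthropic managed offering uses the Claude API ID as is, so it needs no conversion. Check any converted ID against [Model IDs and versioning](https://platform.claude.com/docs/en/about-claude/models/model-ids-and-versions) before you rely on it.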

## Moving between the two offerings

Follow the steps for the offering you’re moving to:

* [Steps for moving to Claude Models on Google Cloud (Anthropic managed)](https://platform.claude.com/docs/en/build-with-claude/claude-models-on-google-cloud/anthropic-managed#migrating-from-google-managed)
* [Steps for moving to Claude Models on Google Cloud (Google managed)](https://platform.claude.com/docs/en/build-with-claude/claude-models-on-google-cloud/google-managed#migrating-from-anthropic-managed)

## Which offering are you using?

The following table lists values that identify each offering. Find a value you already have, such as the host in your request URLs or the SDK client in your code. The heading of the column that contains that value names your offering.

| What to check | [Claude Models on Google Cloud (Anthropic managed)](https://platform.claude.com/docs/en/build-with-claude/claude-models-on-google-cloud/anthropic-managed) | [Claude Models on Google Cloud (Google managed)](https://platform.claude.com/docs/en/build-with-claude/claude-models-on-google-cloud/google-managed) |
| ----- | ----- | ----- |
| **Where your requests go** | `claude.googleapis.com`<br />The URL includes your workspace ID.<br />It ends in a Claude API path, such as `.../invoke/v1/messages`. | One of these Agent Platform hosts:<br />`aiplatform.googleapis.com`<br />`aiplatform.us.rep.googleapis.com`<br />`aiplatform.eu.rep.googleapis.com`<br />`{region}-aiplatform.googleapis.com`<br />The URL path contains `.../publishers/anthropic/models/{model}`.<br />It ends in `:rawPredict` or `:streamRawPredict`. |
| **SDK client in your code** | `AnthropicGoogleCloud`<br />C#: `AnthropicGoogleCloudClient`<br />Go: `googlecloud.NewClient()`<br />Java: `GoogleCloudBackend`<br />PHP: `Anthropic\GoogleCloud\Client`<br />Ruby: `Anthropic::GoogleCloudClient`<br />In every SDK, the client name contains `GoogleCloud` (all lowercase in Go). | `AnthropicVertex`<br />C#: `AnthropicVertexClient`<br />Go: `vertex.WithGoogleAuth()`<br />Java: `VertexBackend`<br />PHP: `Anthropic\Vertex\Client`<br />Ruby: `Anthropic::VertexClient`<br />In every SDK, the client name contains `Vertex` (all lowercase in Go). |
| **IAM roles that grant access** | `roles/claude.admin`<br />`roles/claude.user`<br />`roles/claude.viewer` | Agent Platform IAM roles |
| **Management console** | The Claude Console, at `platform.claude.com`<br />You open it from the Google Cloud console. | The Google Cloud console |
| **Where each offering appears in the Google Cloud console** | The option labeled **Anthropic managed**<br />See [Set up your account](https://platform.claude.com/docs/en/build-with-claude/claude-models-on-google-cloud/anthropic-managed#set-up-your-account). | Claude models in [Model Garden](https://cloud.google.com/model-garden) |
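
Because every client name contains `GoogleCloud` or `Vertex`, a case-insensitive substring check can cover all the SDKs in the table. The following is a minimal sketch, assuming you pass in the name of an Anthropic SDK client. The function name and return strings are hypothetical.

```python
def offering_for_client(client_name: str) -> str:
    """Hypothetical helper: infer the offering from an SDK client name."""
    # Lowercase the name so the all-lowercase Go names also match.
    name = client_name.lower()
    if "googlecloud" in name:
        return "Anthropic managed"
    if "vertex" in name:
        return "Google managed"
    # Any other name matches no client in the table.
    return "unknown"


print(offering_for_client("googlecloud.NewClient()"))  # Anthropic managed
print(offering_for_client("Anthropic::VertexClient"))  # Google managed
```

A substring check is coarse. Names from other libraries that happen to contain `vertex` would also match, so apply it only to Anthropic SDK clients.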

If you call `api.anthropic.com` with an API key, you use neither offering. To move those calls to Claude Models on Google Cloud (Anthropic managed), see [Moving from an existing Anthropic organization](https://platform.claude.com/docs/en/build-with-claude/claude-models-on-google-cloud/anthropic-managed#moving-from-an-existing-anthropic-organization).
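
The request URL check, including the `api.anthropic.com` case, can be sketched as a small classifier. This is a minimal sketch that assumes the hosts in the table are the complete list and that requests don’t pass through a proxy. The function name and return strings are hypothetical, `us-east5` is only a sample region, and `...` stands in for path segments that this page doesn’t list.

```python
from urllib.parse import urlsplit

# Fixed Agent Platform hosts; regional hosts are matched by suffix.
AGENT_PLATFORM_HOSTS = {
    "aiplatform.googleapis.com",
    "aiplatform.us.rep.googleapis.com",
    "aiplatform.eu.rep.googleapis.com",
}


def offering_for_url(url: str) -> str:
    """Hypothetical helper: infer the offering from a request URL."""
    parts = urlsplit(url)
    host = parts.hostname or ""
    if host == "claude.googleapis.com":
        return "Anthropic managed"
    if host == "api.anthropic.com":
        return "neither"
    is_agent_platform = host in AGENT_PLATFORM_HOSTS or host.endswith(
        "-aiplatform.googleapis.com"
    )
    # Require the Anthropic publisher path and a prediction suffix as well.
    is_claude_path = "/publishers/anthropic/models/" in parts.path and (
        parts.path.endswith((":rawPredict", ":streamRawPredict"))
    )
    if is_agent_platform and is_claude_path:
        return "Google managed"
    # Assumption: anything else needs a manual check.
    return "unknown"


# "..." is a placeholder for elided path segments; us-east5 is a sample region.
regional_url = (
    "https://us-east5-aiplatform.googleapis.com/..."
    "/publishers/anthropic/models/claude-haiku-4-5@20251001:rawPredict"
)
print(offering_for_url(regional_url))  # Google managed
print(offering_for_url("https://api.anthropic.com/v1/messages"))  # neither
```

The sketch checks the path as well as the host for Google managed requests, so an Agent Platform URL that isn’t a Claude prediction call returns `unknown`.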

## Next steps

<CardGroup cols={2}>
  <Card title="Claude Models on Google Cloud (Anthropic managed)" icon="cloud" href="https://platform.claude.com/docs/en/build-with-claude/claude-models-on-google-cloud/anthropic-managed">
    Set up your account and make your first request.
  </Card>

  <Card title="Claude Models on Google Cloud (Google managed)" icon="cloud" href="https://platform.claude.com/docs/en/build-with-claude/claude-models-on-google-cloud/google-managed">
    Install an SDK and make your first request.
  </Card>

  <Card title="IAM permissions for Claude Models on Google Cloud (Anthropic managed)" icon="lock" href="https://platform.claude.com/docs/en/api/claude-models-on-google-cloud-anthropic-managed-iam-permissions">
    Look up permissions, roles, and audit log types.
  </Card>
</CardGroup>