---
title: Claude Models on Google Cloud (Anthropic managed)
url: https://platform.claude.com/docs/en/build-with-claude/claude-models-on-google-cloud/anthropic-managed
description: Claude Models on Google Cloud (Anthropic managed) is the Claude API, run by Anthropic and reached through your Google Cloud project.
---

Google Cloud handles access and billing for Claude Models on Google Cloud (Anthropic managed). To compare the two Google Cloud offerings, or to check which one you use, see [Claude Models on Google Cloud](https://platform.claude.com/docs/en/build-with-claude/claude-models-on-google-cloud/overview).

## Set up your account

To set up your account for Claude Models on Google Cloud (Anthropic managed), you need the following:

* Permission to purchase in Google Cloud Marketplace on your billing account
* Permission to enable services on the project
* An [IAM role that lets you open the Claude Console](https://platform.claude.com/docs/en/build-with-claude/claude-models-on-google-cloud/anthropic-managed#using-the-claude-console), which you need for step 4

These steps create a new Anthropic organization for your Google Cloud project. The new organization is separate from any Anthropic organization your company already has, including a Claude Enterprise organization. To move from an existing organization, see [Moving from an existing Anthropic organization](https://platform.claude.com/docs/en/build-with-claude/claude-models-on-google-cloud/anthropic-managed#moving-from-an-existing-anthropic-organization).

If you have an existing discount, contact your Anthropic or Google Cloud account representative before you start these steps. Discounts can’t be applied to past usage.

<Steps>
  <Step title="Subscribe in Marketplace">
    1. Open [Google Cloud Marketplace](https://console.cloud.google.com/marketplace) and find the **Claude Models on Google Cloud (Anthropic managed)** listing.
    2. Click **Subscribe** and complete the purchase flow.
    3. Return to the listing and click **Manage on Console**. This opens the Claude page in the Google Cloud console.

    To return later, open the [Claude page in the Google Cloud console](https://console.cloud.google.com/agent-platform/claude-platform), select your project, and then select **Anthropic managed**.
  </Step>

  <Step title="Enable the services">
    Enable two services on every project that calls Claude Models on Google Cloud (Anthropic managed):

    * `claude.googleapis.com` serves the API for Claude Models on Google Cloud (Anthropic managed) and defines its IAM permissions. Calls fail if this service isn’t enabled.
    * `anthropic-managed-claude.cloudpartnerservices.goog` is the Marketplace service that attributes the project’s usage to your subscription.

    ```bash CLI
    gcloud services enable claude.googleapis.com \
      anthropic-managed-claude.cloudpartnerservices.goog \
      --project=my-project-id
    ```

    Replace `my-project-id` with your project ID.

    You can also enable both from the Claude page or from **APIs & Services**. Enabling is a one-time step for each project. To check that both services are enabled, run `gcloud services list --enabled --project=my-project-id` and look for both names.
  </Step>

  <Step title="Set up your Anthropic organization">
    1. On the Claude page, click **Activate**.
    2. In the Anthropic setup flow, enter a contact email address.
    3. Open the setup link sent to that address.
    4. Fill in the organization’s name, entity type, country, and intended use.
    5. Accept Anthropic’s Commercial Terms of Service and Usage Policy.

    Anthropic uses the contact address for setup and service notices. If you [enable HIPAA readiness](https://platform.claude.com/docs/en/build-with-claude/claude-models-on-google-cloud/anthropic-managed#hipaa-readiness), Anthropic also records this address with your acceptance of the Business Associate Agreement (BAA). For how people open the Claude Console after setup, see [Using the Claude Console](https://platform.claude.com/docs/en/build-with-claude/claude-models-on-google-cloud/anthropic-managed#using-the-claude-console).
  </Step>

  <Step title="Open the Claude Console">
    When your Anthropic organization is active, the button on the Claude page changes to **Open Claude Console**. Click it. Google Cloud checks your IAM access and then redirects your browser to `platform.claude.com`, where you’re signed in to the new organization.

    If Google asks you to allow the Claude Console, see [Allow the Claude Console in Google Workspace](https://platform.claude.com/docs/en/build-with-claude/claude-models-on-google-cloud/anthropic-managed#allow-the-claude-console-in-google-workspace).

    While you’re in the Claude Console, [find your workspace ID](https://platform.claude.com/docs/en/build-with-claude/claude-models-on-google-cloud/anthropic-managed#find-your-workspace-id) and copy it. Everyone who calls Claude Models on Google Cloud (Anthropic managed) needs this ID, so share it with your developers.
  </Step>
</Steps>

To add another project, repeat these steps in that project, starting from step 2.
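
If you set up several projects, you can script the service check from step 2. The following is a minimal sketch, assuming the gcloud CLI is installed and signed in, and that `--format=value(config.name)` prints one service name per line. The helper names `missing_services` and `check_project` are hypothetical.

```python
import subprocess

# The two services that step 2 requires on every project.
REQUIRED_SERVICES = {
    "claude.googleapis.com",
    "anthropic-managed-claude.cloudpartnerservices.goog",
}


def missing_services(enabled_listing: str) -> list:
    """Hypothetical helper: required services absent from a one-name-per-line listing."""
    enabled = {line.strip() for line in enabled_listing.splitlines()}
    return sorted(REQUIRED_SERVICES - enabled)


def check_project(project_id: str) -> list:
    """Hypothetical helper: ask gcloud for the enabled services and report the gaps."""
    result = subprocess.run(
        [
            "gcloud", "services", "list", "--enabled",
            f"--project={project_id}",
            # Assumption: this projection prints only the service names.
            "--format=value(config.name)",
        ],
        capture_output=True,
        text=True,
        check=True,  # Raise if gcloud exits with an error.
    )
    return missing_services(result.stdout)
```

An empty list from `check_project("my-project-id")` means both services are enabled on that project.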

### Troubleshooting account setup

If you run into one of the following problems while you set up Claude Models on Google Cloud (Anthropic managed), apply its fix:

* **`gcloud services enable` can’t find `anthropic-managed-claude.cloudpartnerservices.goog`:** Run the command as the account that completed the Marketplace purchase, or contact your Anthropic account representative.
* **A permission error on your first API call:** Check that `claude.googleapis.com` is enabled on the project you’re calling, and that the caller has `roles/claude.user` or `roles/claude.admin` on that project. For what each role allows, see [IAM roles](https://platform.claude.com/docs/en/build-with-claude/claude-models-on-google-cloud/anthropic-managed#iam-roles). A new role grant or a newly enabled service can take a moment to apply.
* **“Signed in as a different account” after following the setup link:** Click **Log out and continue**. Then use the email address you entered in step 3.
* **The button says “Finish Setup” instead of “Open Claude Console”:** Your Anthropic organization exists, but its setup isn’t complete. An administrator must finish the organization details form from step 3.
* **“Access blocked” on a Google page:** Ask your Google Workspace or Cloud Identity administrator to follow the steps in [Allow the Claude Console in Google Workspace](https://platform.claude.com/docs/en/build-with-claude/claude-models-on-google-cloud/anthropic-managed#allow-the-claude-console-in-google-workspace).
* **The Usage page shows no data after your first API call:** Usage data can take a few minutes to appear in the Claude Console.
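
For the permission error, you can inspect the project’s IAM policy directly. The following is a minimal sketch, assuming the JSON that `gcloud projects get-iam-policy my-project-id --format=json` prints, with a `bindings` list of `role` and `members` entries. The helper name `calling_roles` is hypothetical.

```python
import json

# Either of these roles lets a caller send API requests.
CALLING_ROLES = {"roles/claude.user", "roles/claude.admin"}


def calling_roles(policy_json: str, member: str) -> list:
    """Hypothetical helper: calling roles bound directly to `member` in the policy."""
    policy = json.loads(policy_json)
    return sorted(
        binding["role"]
        # Assumption: each binding has "role" and "members" keys.
        for binding in policy.get("bindings", [])
        if binding["role"] in CALLING_ROLES and member in binding.get("members", [])
    )
```

Pass the member in IAM form, such as `user:you@example.com`. The sketch finds only direct grants on the project. It doesn’t expand groups, inherited grants, or custom roles, so an empty result isn’t proof that the caller lacks access.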

## Manage access

### IAM roles

Claude Models on Google Cloud (Anthropic managed) has three predefined IAM roles. Grant roles on the project.

| Role | Display name | What it allows |
| ----- | ----- | ----- |
| `roles/claude.viewer` | Claude Viewer | Every `get` and `list` permission on workspace resources.<br />This role is read-only. |
| `roles/claude.user` | Claude User | Everything `roles/claude.viewer` allows, plus creating and changing workspace resources.<br />This includes sending messages and counting tokens. It also includes managing batches, files, skills, and Claude Managed Agents resources. |
| `roles/claude.admin` | Claude Admin | Everything `roles/claude.user` allows, plus the permissions checked on your Anthropic organization.<br />Organization-level routes act on your Anthropic organization as a whole, not on one workspace. |

For example, the following command lets a service account call Claude Models on Google Cloud (Anthropic managed):

```bash CLI
gcloud projects add-iam-policy-binding my-project-id \
  --member="serviceAccount:my-app@my-project-id.iam.gserviceaccount.com" \
  --role="roles/claude.user"
```

For permissions, predefined roles, and audit log types, see [IAM permissions for Claude Models on Google Cloud (Anthropic managed)](https://platform.claude.com/docs/en/api/claude-models-on-google-cloud-anthropic-managed-iam-permissions).
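
Because each role includes the one before it, you can pick the narrowest role that covers what an identity does. The following is a minimal sketch of that choice. The capability labels (`read`, `write`, `organization`) and the helper name `narrowest_role` are hypothetical shorthand for the table’s descriptions, not IAM permission names.

```python
# Hypothetical labels summarizing the roles table, ordered from narrowest to broadest.
ROLE_CAPABILITIES = [
    ("roles/claude.viewer", {"read"}),
    ("roles/claude.user", {"read", "write"}),
    ("roles/claude.admin", {"read", "write", "organization"}),
]


def narrowest_role(needs: set) -> str:
    """Hypothetical helper: the first role whose capabilities cover every need."""
    for role, capabilities in ROLE_CAPABILITIES:
        if needs <= capabilities:  # Subset test: the role covers all needs.
            return role
    raise ValueError(f"No predefined role covers: {sorted(needs)}")


# Sending messages counts as creating workspace resources.
print(narrowest_role({"write"}))  # roles/claude.user
```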

Enabling `claude.googleapis.com` creates a service agent for the project. Don’t remove the service agent’s role grants: without them, Claude Models on Google Cloud (Anthropic managed) stops working in the project.

### Using the Claude Console

With Claude Models on Google Cloud (Anthropic managed), you can’t use an email address to sign in to your Anthropic organization. Instead, click **Open Claude Console** on the [Claude page](https://platform.claude.com/docs/en/build-with-claude/claude-models-on-google-cloud/anthropic-managed#set-up-your-account) in the Google Cloud console. Google Cloud IAM controls who can open the Claude Console. Of the three predefined [IAM roles](https://platform.claude.com/docs/en/build-with-claude/claude-models-on-google-cloud/anthropic-managed#iam-roles), only `roles/claude.admin` on the project lets you open the Claude Console.

#### Allow the Claude Console in Google Workspace

When you open the Claude Console, Google might show a consent screen that asks you to allow it. Select the Google account you use in the Google Cloud console. If Google shows a checkbox labeled **See, create, edit, and delete your Anthropic-managed Claude Platform resources**, select it, then click **Continue**. If you don’t select it, the Claude Console can’t connect and asks you to try again.

The consent screen applies only to the Claude Console, not to API and SDK calls from your own code. If you sign in with Workforce Identity Federation, you don’t get this consent screen.

Google treats the Claude Console as a third-party app. Your Google Workspace or Cloud Identity administrator controls the **Unconfigured third-party apps** setting at **Security > Access and data control > API controls > Settings** in the Google Admin console. If that setting is anything other than **Allow users to access any third-party apps**, Google can block people instead of showing the consent screen. Blocked people can’t use the Claude Console until the administrator allows the app. If your administrator restricts Google services, they might also need to allow the app.

To allow the Claude Console, an administrator with the **Service Settings** privilege follows these steps in the Google Admin console:

1. Go to **Security > Access and data control > API controls**.

2. Click **Manage App Access**.

3. Under **Configured apps**, click **Configure new app**.

4. Enter the following client ID, then click **Search**:

   ```text wrap
   713353885684-ipfv4m15r2hpjl35kb76napu1lghk3mc.apps.googleusercontent.com
   ```

5. Click the app in the search results.

6. For **Scope**, choose one of the following, then click **Continue**:

   * To cover the people with `roles/claude.admin`, click **Select org units**, click **Include organizations**, select the checkbox for each organizational unit they’re in, then click **Select**.
   * To cover everyone, leave the top organizational unit selected.

7. For **Access to Google data**, choose one of the following, then click **Continue**:

   * **Specific Google data:** The app can request only the scopes you specify. Specify all of these scopes:

     * `openid`
     * `email` (also written `https://www.googleapis.com/auth/userinfo.email`)
     * `https://www.googleapis.com/auth/claude.api`

   * **Limited:** The app can access only unrestricted Google services. Choose this if your organization doesn’t restrict any Google services.

   * **Trusted:** The app can access all Google services, both restricted and unrestricted. Choose this only if you can’t use either of the preceding options. The Claude Console requests only the scopes listed earlier, but **Trusted** doesn’t limit it to them.

8. Review the settings, then click **Finish**.

If the app is already listed under **Configured apps**, replace steps 3–5: point to it and click **Change access**. If someone requested access to it, replace steps 2–5: click **Apps pending review**, point to the app, and click **Configure access**. Then, make the same choices as in steps 6 and 7.

Changes can take up to 24 hours to take effect. For more about these settings, see [Control which apps access Google Workspace data](https://knowledge.workspace.google.com/admin/apps/control-which-apps-access-google-workspace-data) in Google’s documentation.

Google shows a blocked person an “Access blocked” page with an error code such as `access_not_configured` or `admin_policy_enforced`. The page can show a message from the administrator or offer a way to request access. To remove the block, the administrator follows the steps in this section.

### Workspaces

In Claude Models on Google Cloud (Anthropic managed), setup creates your Anthropic organization with one workspace, the Default Workspace. To create more workspaces, [open the Claude Console](https://platform.claude.com/docs/en/build-with-claude/claude-models-on-google-cloud/anthropic-managed#using-the-claude-console) and go to **Settings > Workspaces**. On the same page, you can rename or archive any workspace except the Default Workspace. Each workspace has its own [workspace ID](https://platform.claude.com/docs/en/build-with-claude/claude-models-on-google-cloud/anthropic-managed#find-your-workspace-id). Files, skills, batches, Claude Managed Agents sessions, and other workspace resources belong to the workspace whose ID you [set for the request](https://platform.claude.com/docs/en/build-with-claude/claude-models-on-google-cloud/anthropic-managed#project-location-and-workspace-resolution).

You grant [IAM roles](https://platform.claude.com/docs/en/build-with-claude/claude-models-on-google-cloud/anthropic-managed#iam-roles) on the project, so a role applies to every workspace in that project. When teams need separate access, give each team its own Google Cloud project. Each project has its own Anthropic organization, so repeat the [setup steps](https://platform.claude.com/docs/en/build-with-claude/claude-models-on-google-cloud/anthropic-managed#set-up-your-account) in each project, starting from step 2.
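
The project is the access boundary, and the workspace is the resource boundary. The following is a minimal sketch of that distinction. The team names, project IDs, workspace IDs, and helper names are all hypothetical.

```python
from dataclasses import dataclass


@dataclass(frozen=True)
class Target:
    """Hypothetical record: where a team sends its requests."""
    project: str
    workspace_id: str


def shares_access(a: Target, b: Target) -> bool:
    # Roles are granted on the project, so they cover every workspace in it.
    return a.project == b.project


def shares_resources(a: Target, b: Target) -> bool:
    # Files, skills, and batches belong to a single workspace.
    return shares_access(a, b) and a.workspace_id == b.workspace_id


# Hypothetical layout: two workspaces in one project, plus a separate project.
search_dev = Target("search-project", "wrkspc_dev")
search_prod = Target("search-project", "wrkspc_prod")
finance = Target("finance-project", "wrkspc_fin")

print(shares_access(search_dev, search_prod))     # True
print(shares_resources(search_dev, search_prod))  # False
print(shares_access(search_prod, finance))        # False
```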

## Before making API calls

To call Claude Models on Google Cloud (Anthropic managed), you need the following:

1. A Google Cloud project with an active subscription and an Anthropic organization whose setup is complete. See [Set up your account](https://platform.claude.com/docs/en/build-with-claude/claude-models-on-google-cloud/anthropic-managed#set-up-your-account).
2. The [gcloud CLI](https://cloud.google.com/sdk/docs/install) installed, for local development.
3. The `roles/claude.user` role, granted on the project to the identity that makes the calls.
4. Application Default Credentials for that identity. See [Authentication](https://platform.claude.com/docs/en/build-with-claude/claude-models-on-google-cloud/anthropic-managed#authentication).
5. Your project ID and your [workspace ID](https://platform.claude.com/docs/en/build-with-claude/claude-models-on-google-cloud/anthropic-managed#find-your-workspace-id).

To grant the role to your own account for local development, run the following command. You need permission to change the project’s IAM policy.

```bash CLI
gcloud projects add-iam-policy-binding my-project-id \
  --member="user:you@example.com" \
  --role="roles/claude.user"
```

Replace `my-project-id` with your project ID and `you@example.com` with your Google account’s email address. To see which project gcloud is using, run `gcloud config get-value project`. For service accounts and the other roles, see [IAM roles](https://platform.claude.com/docs/en/build-with-claude/claude-models-on-google-cloud/anthropic-managed#iam-roles).

### Find your workspace ID

To find your workspace ID for Claude Models on Google Cloud (Anthropic managed), [open the Claude Console](https://platform.claude.com/docs/en/build-with-claude/claude-models-on-google-cloud/anthropic-managed#using-the-claude-console) and go to **Settings > Workspaces**. The ID starts with `wrkspc_`. If you can’t open the Claude Console, ask someone who can open it to send you the ID.

Set the project and workspace as environment variables so that the SDK client and the [`ant` CLI](https://platform.claude.com/docs/en/cli-sdks-libraries/cli/quickstart) pick them up:

```bash CLI
export ANTHROPIC_GOOGLE_CLOUD_PROJECT="my-project-id"
export ANTHROPIC_GOOGLE_CLOUD_WORKSPACE_ID="wrkspc_01AbCdEf23GhIj"
```
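
A startup check can catch a missing variable or a value pasted into the wrong one before the first request. The following is a minimal sketch that relies only on the `wrkspc_` prefix described earlier. The helper name `config_problems` is hypothetical.

```python
import os
from typing import Mapping


def config_problems(env: Mapping[str, str]) -> list:
    """Hypothetical helper: describe anything wrong with the two variables."""
    problems = []
    if not env.get("ANTHROPIC_GOOGLE_CLOUD_PROJECT"):
        problems.append("ANTHROPIC_GOOGLE_CLOUD_PROJECT is not set")

    workspace_id = env.get("ANTHROPIC_GOOGLE_CLOUD_WORKSPACE_ID", "")
    if not workspace_id:
        problems.append("ANTHROPIC_GOOGLE_CLOUD_WORKSPACE_ID is not set")
    elif not workspace_id.startswith("wrkspc_"):
        # Checks only the prefix, not that the workspace exists.
        problems.append("The workspace ID should start with wrkspc_")
    return problems


for problem in config_problems(os.environ):
    print(problem)
```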

### Install an SDK

The [SDK client](https://platform.claude.com/docs/en/cli-sdks-libraries/overview) for Claude Models on Google Cloud (Anthropic managed) is `AnthropicGoogleCloud` (csharp: `AnthropicGoogleCloudClient`; go: `googlecloud.NewClient()`; java: `GoogleCloudBackend`; php: `Anthropic\GoogleCloud\Client`; ruby: `Anthropic::GoogleCloudClient`; rust: `google_cloud::Client`). The client resolves your Google credentials and builds the base URL from your project, location, and workspace ID.

<Note>
  The SDK client for Claude Models on Google Cloud (Anthropic managed) is in beta.
</Note>

Install the package that provides the client:

<Tabs>
  <Tab title="Python">
    ```bash
    pip install -U "anthropic[google_cloud]"
    ```
  </Tab>

  <Tab title="TypeScript">
    ```bash
    npm install @anthropic-ai/google-cloud-sdk
    ```
  </Tab>

  <Tab title="C#">
    ```bash
    dotnet add package Anthropic.GoogleCloud
    ```
  </Tab>

  <Tab title="Go">
    ```bash
    go get github.com/anthropics/anthropic-sdk-go/v2/googlecloud
    ```
  </Tab>

  <Tab title="Java">
    <Tabs>
      <Tab title="Gradle">
        ```kotlin
        implementation("com.anthropic:anthropic-java:3.27.0")
        implementation("com.anthropic:anthropic-java-google-cloud:3.27.0")
        ```
      </Tab>

      <Tab title="Maven">
        ```xml
        <dependency>
            <groupId>com.anthropic</groupId>
            <artifactId>anthropic-java</artifactId>
            <version>3.27.0</version>
        </dependency>
        <dependency>
            <groupId>com.anthropic</groupId>
            <artifactId>anthropic-java-google-cloud</artifactId>
            <version>3.27.0</version>
        </dependency>
        ```
      </Tab>
    </Tabs>
  </Tab>

  <Tab title="PHP">
    ```bash
    composer require anthropic-ai/sdk google/auth
    ```
  </Tab>

  <Tab title="Ruby">
    ```bash
    gem install anthropic googleauth
    ```
  </Tab>

  <Tab title="Rust">
    ```bash
    cargo add anthropic --features google-cloud
    cargo add tokio --features macros,rt-multi-thread
    ```
  </Tab>
</Tabs>

To use the `ant` CLI instead, [install or update the CLI](https://platform.claude.com/docs/en/cli-sdks-libraries/cli/quickstart#installation) to the latest version. A version that doesn’t support Claude Models on Google Cloud (Anthropic managed) ignores the `ANTHROPIC_GOOGLE_CLOUD_*` variables and does one of the following:

* Sends the request to the Claude API with any other credential you’ve set up
* Fails with an authentication error

## Making requests

Claude Models on Google Cloud (Anthropic managed) serves Claude API endpoints under a base URL that names your project, a location, and your workspace:

```text wrap
https://claude.googleapis.com/v1/projects/{project}/locations/global/workspaces/{workspace}/invoke
```

The [organization-level routes](https://platform.claude.com/docs/en/build-with-claude/claude-models-on-google-cloud/anthropic-managed#iam-roles) under `/v1/organizations/`, the [user profile](https://platform.claude.com/docs/en/manage-claude/user-profiles) routes under `/v1/user_profiles`, and the routes under `/v1/compliance/` use a base URL without the workspace:

```text wrap
https://claude.googleapis.com/v1/projects/{project}/locations/global/claudeOrganization/invoke
```

If you don’t [set the base URL](https://platform.claude.com/docs/en/build-with-claude/claude-models-on-google-cloud/anthropic-managed#project-location-and-workspace-resolution), the latest version of the SDK client chooses between these two for each request.
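
If you build URLs yourself, you make the same choice. The following is a minimal sketch, assuming a prefix match on the three route groups listed earlier. It isn’t the SDK’s implementation, and the helper name `base_url_for` is hypothetical.

```python
# Route groups that use the base URL without the workspace.
ORGANIZATION_PREFIXES = ("/v1/organizations/", "/v1/user_profiles", "/v1/compliance/")


def base_url_for(path: str, project: str, workspace: str) -> str:
    """Hypothetical helper: pick the base URL for a Claude API path."""
    root = f"https://claude.googleapis.com/v1/projects/{project}/locations/global"
    # Assumption: a prefix match is enough to classify the route.
    if path.startswith(ORGANIZATION_PREFIXES):
        return f"{root}/claudeOrganization/invoke"
    return f"{root}/workspaces/{workspace}/invoke"


print(base_url_for("/v1/messages", "my-project-id", "wrkspc_01AbCdEf23GhIj"))
print(base_url_for("/v1/user_profiles", "my-project-id", "wrkspc_01AbCdEf23GhIj"))
```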

Append the Claude API path to the base URL. For example, the [Messages API](https://platform.claude.com/docs/en/api/messages/create) is at `.../invoke/v1/messages`. Three things differ from a Claude API request:

* **Base URL:** The project-scoped URLs shown earlier, in place of `https://api.anthropic.com`.
* **Authentication:** An `Authorization: Bearer` header with a Google access token. Don’t send an `x-api-key` header.
* **Workspace:** The workspace ID is part of the URL. Don’t send an `anthropic-workspace-id` header.

Everything else is the same as on the Claude API, including the following:

* The `anthropic-version` and `anthropic-beta` headers
* The request body
* Streaming
* The response

One exception is request size: Messages and Token Counting requests have a lower limit. For that limit, see the API overview’s [Request size limits](https://platform.claude.com/docs/en/api/overview#request-size-limits) section.

Code samples elsewhere in this documentation create the Claude API client and read an API key. To run one with Claude Models on Google Cloud (Anthropic managed), replace its import and client constructor with the ones in the following examples. For a cURL sample, apply the three differences listed earlier.
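
The three differences can be sketched as one transformation of a Claude API URL and its headers. This minimal sketch assumes a workspace-level route, and the helper name `adapt_request` is hypothetical. The request body doesn’t change.

```python
CLAUDE_API_BASE = "https://api.anthropic.com"

# Headers to drop: the API key, the workspace header, and any existing Authorization value.
DROPPED_HEADERS = {"x-api-key", "anthropic-workspace-id", "authorization"}


def adapt_request(url: str, headers: dict, project: str, workspace: str, token: str):
    """Hypothetical helper: return (url, headers) for the Google Cloud gateway."""
    if not url.startswith(CLAUDE_API_BASE + "/"):
        raise ValueError("Expected a Claude API URL")

    # Base URL and workspace: assumes a workspace-level route such as /v1/messages.
    base = (
        f"https://claude.googleapis.com/v1/projects/{project}"
        f"/locations/global/workspaces/{workspace}/invoke"
    )
    new_url = base + url[len(CLAUDE_API_BASE):]

    # Authentication: keep the other headers, such as anthropic-version, and add the token.
    new_headers = {k: v for k, v in headers.items() if k.lower() not in DROPPED_HEADERS}
    new_headers["Authorization"] = f"Bearer {token}"
    return new_url, new_headers
```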

Before running these examples, complete the steps in [Before making API calls](https://platform.claude.com/docs/en/build-with-claude/claude-models-on-google-cloud/anthropic-managed#before-making-api-calls). If you have a zero data retention (ZDR) arrangement, [check that it applies to Claude Opus 5.6](https://platform.claude.com/docs/en/build-with-claude/claude-models-on-google-cloud/anthropic-managed#data-retention) before you call that model.

<CodeGroup>
  ```bash cURL
  curl "https://claude.googleapis.com/v1/projects/$ANTHROPIC_GOOGLE_CLOUD_PROJECT/locations/global/workspaces/$ANTHROPIC_GOOGLE_CLOUD_WORKSPACE_ID/invoke/v1/messages" \
    -H "Authorization: Bearer $(gcloud auth application-default print-access-token)" \
    -H "content-type: application/json" \
    -H "anthropic-version: 2026-10-21" \
    -d '{
      "model": "claude-opus-5-6",
      "max_tokens": 1024,
      "messages": [
        {"role": "user", "content": "Hello, Claude"}
      ]
    }'
  ```

  ```bash CLI
  ant messages create \
    --model claude-opus-5-6 \
    --max-tokens 1024 \
    --message '{role: user, content: "Hello, Claude"}'
  ```

  ```python Python
  from anthropic import AnthropicGoogleCloud

  client = AnthropicGoogleCloud()

  message = client.messages.create(
      model="claude-opus-5-6",
      max_tokens=1024,
      messages=[{"role": "user", "content": "Hello, Claude"}],
  )
  print(message)
  ```

  ```typescript TypeScript
  import { AnthropicGoogleCloud } from "@anthropic-ai/google-cloud-sdk";

  const client = new AnthropicGoogleCloud();

  const message = await client.messages.create({
    model: "claude-opus-5-6",
    max_tokens: 1024,
    messages: [{ role: "user", content: "Hello, Claude" }]
  });
  console.log(message);
  ```

  ```csharp C#
  using Anthropic.GoogleCloud;
  using Anthropic.Models.Messages;

  var client = new AnthropicGoogleCloudClient();

  var parameters = new MessageCreateParams
  {
      Model = Model.ClaudeOpus5_6,
      MaxTokens = 1024,
      Messages = [new UserMessageParam { Content = "Hello, Claude" }]
  };

  var message = await client.Messages.Create(parameters);
  Console.WriteLine(message);
  ```

  ```go Go
  package main

  import (
  	"context"
  	"fmt"

  	"github.com/anthropics/anthropic-sdk-go/v2"
  	"github.com/anthropics/anthropic-sdk-go/v2/googlecloud"
  )

  func main() {
  	client, err := googlecloud.NewClient(context.Background(), googlecloud.ClientConfig{})
  	if err != nil {
  		panic(err)
  	}

  	message, err := client.Messages.New(context.Background(), anthropic.MessageNewParams{
  		Model:     anthropic.ModelClaudeOpus5_6,
  		MaxTokens: 1024,
  		Messages: []anthropic.MessageParam{
  			anthropic.NewUserMessage(anthropic.NewTextBlock("Hello, Claude")),
  		},
  	})
  	if err != nil {
  		panic(err)
  	}

  	fmt.Println(message)
  }
  ```

  ```java Java
  import com.anthropic.client.AnthropicClient;
  import com.anthropic.client.okhttp.AnthropicOkHttpClient;
  import com.anthropic.googlecloud.backends.GoogleCloudBackend;
  import com.anthropic.models.messages.Message;
  import com.anthropic.models.messages.MessageCreateParams;
  import com.anthropic.models.messages.Model;

  void main() {
      AnthropicClient client = AnthropicOkHttpClient.builder()
          .backend(GoogleCloudBackend.fromEnv())
          .build();

      Message message = client.messages().create(
          MessageCreateParams.builder()
              .model(Model.CLAUDE_OPUS_5_6)
              .maxTokens(1024)
              .addUserMessage("Hello, Claude")
              .build()
      );

      IO.println(message);
  }
  ```

  ```php PHP
  <?php

  // Load the packages installed with Composer.
  require __DIR__ . '/vendor/autoload.php';

  use Anthropic\GoogleCloud\Client;
  use Anthropic\Messages\Model;

  $client = new Client();

  $message = $client->messages->create(
      model: Model::CLAUDE_OPUS_5_6,
      maxTokens: 1024,
      messages: [['role' => 'user', 'content' => 'Hello, Claude']],
  );

  echo $message;
  ```

  ```ruby Ruby
  require "anthropic"

  client = Anthropic::GoogleCloudClient.new

  message = client.messages.create(
    model: Anthropic::Model::CLAUDE_OPUS_5_6,
    max_tokens: 1024,
    messages: [{ role: "user", content: "Hello, Claude" }]
  )

  puts message
  ```

  ```rust Rust
  use anthropic::{
      platforms::google_cloud,
      types::messages::{MessageCreateParams, MessageParam, Model},
  };

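  // `.await` and `?` need an async function that returns a Result.
  #[tokio::main]
  async fn main() -> Result<(), Box<dyn std::error::Error>> {
      let client = google_cloud::Client::from_env()?;

      let question = MessageParam::user("Hello, Claude");
      let params = MessageCreateParams::new(Model::ClaudeOpus5_6, [question], 1024);
      let message = client.messages().create(params).await?;
      println!("{message:#?}");
      Ok(())
  }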
  ```
</CodeGroup>

To call the API over raw HTTP, send an access token from Application Default Credentials. On a machine with the gcloud CLI, `gcloud auth application-default print-access-token` prints one. Access tokens are short-lived, so generate a new one when you need it instead of storing it. For other credential sources, see [Authentication](https://platform.claude.com/docs/en/build-with-claude/claude-models-on-google-cloud/anthropic-managed#authentication).
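
The following is a minimal sketch of a raw HTTP call that uses only the Python standard library and fetches a new token for each request. It assumes the gcloud CLI is installed and the two `ANTHROPIC_GOOGLE_CLOUD_*` variables are set. The helper names are hypothetical.

```python
import json
import os
import subprocess
import urllib.request


def adc_access_token() -> str:
    """Hypothetical helper: get a new short-lived token from the gcloud CLI."""
    result = subprocess.run(
        ["gcloud", "auth", "application-default", "print-access-token"],
        capture_output=True,
        text=True,
        check=True,
    )
    return result.stdout.strip()


def build_request(project: str, workspace: str, token: str, prompt: str):
    """Hypothetical helper: the same request as the cURL example."""
    url = (
        f"https://claude.googleapis.com/v1/projects/{project}"
        f"/locations/global/workspaces/{workspace}/invoke/v1/messages"
    )
    body = {
        "model": "claude-opus-5-6",
        "max_tokens": 1024,
        "messages": [{"role": "user", "content": prompt}],
    }
    headers = {
        "Authorization": f"Bearer {token}",
        "content-type": "application/json",
        "anthropic-version": "2026-10-21",
    }
    return urllib.request.Request(
        url, data=json.dumps(body).encode("utf-8"), headers=headers, method="POST"
    )


def send_message(prompt: str) -> dict:
    """Hypothetical helper: send the request and parse the JSON response."""
    request = build_request(
        os.environ["ANTHROPIC_GOOGLE_CLOUD_PROJECT"],
        os.environ["ANTHROPIC_GOOGLE_CLOUD_WORKSPACE_ID"],
        adc_access_token(),
        prompt,
    )
    # urlopen raises urllib.error.HTTPError for 4xx and 5xx responses.
    with urllib.request.urlopen(request) as response:
        return json.load(response)
```

Call `send_message("Hello, Claude")` to send the request. Running gcloud for every request is simple but slow, so the SDK client is usually a better fit for production code.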

### API model IDs

Claude Models on Google Cloud (Anthropic managed) uses the same model IDs as the Claude API. It offers the following models:

| Model | Model ID |
| :---- | :---- |
| Claude Fable 5.2 | `claude-fable-5-2` |
| Claude Mythos 5.2 ([limited availability](https://support.claude.com/articles/14604842)) | `claude-mythos-5-2` |
| Claude Fable 5.1 | `claude-fable-5-1` |
| Claude Mythos 5.1 ([limited availability](https://support.claude.com/articles/14604842)) | `claude-mythos-5-1` |
| Claude Fable 5 | `claude-fable-5` |
| Claude Mythos 5 ([limited availability](https://support.claude.com/articles/14604842)) | `claude-mythos-5` |
| Claude Opus 5.6 | `claude-opus-5-6` |
| Claude Opus 5.5 | `claude-opus-5-5` |
| Claude Opus 5 | `claude-opus-5` |
| Claude Opus 4.8 | `claude-opus-4-8` |
| Claude Opus 4.7 | `claude-opus-4-7` |
| Claude Opus 4.6 | `claude-opus-4-6` |
| Claude Opus 4.5 ([deprecated](https://platform.claude.com/docs/en/about-claude/model-deprecations)) | `claude-opus-4-5-20251101` |
| Claude Sonnet 5.6 | `claude-sonnet-5-6` |
| Claude Sonnet 5.5 | `claude-sonnet-5-5` |
| Claude Sonnet 5 | `claude-sonnet-5` |
| Claude Sonnet 4.6 | `claude-sonnet-4-6` |
| Claude Haiku 5.5 | `claude-haiku-5-5` |
| Claude Haiku 4.5 | `claude-haiku-4-5-20251001` |

Claude Models on Google Cloud (Anthropic managed) follows the Claude API’s lifecycle schedule. For the dates, see [Model deprecations](https://platform.claude.com/docs/en/about-claude/model-deprecations). To compare models, see [Models overview](https://platform.claude.com/docs/en/models/overview).

A request for a model that your Anthropic organization doesn’t have access to returns a [404 `not_found_error`](https://platform.claude.com/docs/en/api/errors#http-errors).
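
If your code can work with more than one model, it can use this error to move on to the next candidate. The following is a minimal sketch, assuming the error type is at `error.type` in the response body. The helper name `send_with_fallback` and its `send` callback, which returns a status code and a parsed body, are hypothetical.

```python
from typing import Callable, Iterable, Tuple


def send_with_fallback(
    models: Iterable[str], send: Callable[[str], Tuple[int, dict]]
) -> Tuple[str, int, dict]:
    """Hypothetical helper: try each model until one doesn't return not_found_error."""
    for model in models:
        status, body = send(model)
        # Assumption: error bodies look like {"error": {"type": ...}}.
        error_type = body.get("error", {}).get("type")
        if status == 404 and error_type == "not_found_error":
            continue  # Treat the model as unavailable and try the next one.
        return model, status, body  # Success or a different error: stop here.
    raise LookupError("Every candidate model returned not_found_error")
```

A `not_found_error` can have other causes, such as a mistyped model ID, so log the skipped models instead of discarding the errors.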

## Project, location, and workspace resolution

The client for Claude Models on Google Cloud (Anthropic managed) takes the settings in the following table. A value you pass when you create the client takes precedence over the environment variable. To set the project and workspace ID explicitly, pass `project` (go: `Project`; java, rust: `.project()`; csharp: `GoogleCloudClientOptions.Project`; cli: `--google-cloud-project`) and `workspace_id` (typescript, php: `workspaceId`; go: `WorkspaceID`; java: `.workspaceId()`; csharp: `GoogleCloudClientOptions.WorkspaceId`; cli: `--google-cloud-workspace-id`; rust: `.workspace_id()`).

| Setting | Environment variable | If unset |
| ----- | ----- | ----- |
| Project ID | `ANTHROPIC_GOOGLE_CLOUD_PROJECT`, then `GOOGLE_CLOUD_PROJECT` | The project that Application Default Credentials reports, when the credential type carries one |
| Workspace ID | `ANTHROPIC_GOOGLE_CLOUD_WORKSPACE_ID` | The client raises an error unless you set the base URL. [Organization-level routes](https://platform.claude.com/docs/en/build-with-claude/claude-models-on-google-cloud/anthropic-managed#iam-roles), [user profile](https://platform.claude.com/docs/en/manage-claude/user-profiles) routes, and the routes under `/v1/compliance/` don’t need a workspace ID. |
| Location | `ANTHROPIC_GOOGLE_CLOUD_LOCATION` | `global` |
| Base URL | `ANTHROPIC_GOOGLE_CLOUD_BASE_URL` | Derived from the project, location, and workspace ID |
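
The table’s lookup order can be sketched as follows for a workspace-level route. This is a minimal sketch, not the SDK’s implementation. It assumes the location fills the `locations/` segment of the URL. The helper name `resolve_base_url` and the `adc_project` parameter, which stands for the project that Application Default Credentials reports, are hypothetical.

```python
from typing import Mapping, Optional


def resolve_base_url(
    env: Mapping[str, str],
    project: Optional[str] = None,
    workspace_id: Optional[str] = None,
    location: Optional[str] = None,
    base_url: Optional[str] = None,
    adc_project: Optional[str] = None,  # Hypothetical: the project ADC reports, if any.
) -> str:
    """Hypothetical helper: explicit value first, then environment, then default."""
    base_url = base_url or env.get("ANTHROPIC_GOOGLE_CLOUD_BASE_URL")
    if base_url:
        return base_url  # A base URL you set is used as is.

    project = (
        project
        or env.get("ANTHROPIC_GOOGLE_CLOUD_PROJECT")
        or env.get("GOOGLE_CLOUD_PROJECT")
        or adc_project
    )
    workspace_id = workspace_id or env.get("ANTHROPIC_GOOGLE_CLOUD_WORKSPACE_ID")
    location = location or env.get("ANTHROPIC_GOOGLE_CLOUD_LOCATION") or "global"

    if not project or not workspace_id:
        raise ValueError("Set a project and a workspace ID, or set the base URL")
    # Assumption: the location fills the locations/ segment.
    return (
        f"https://claude.googleapis.com/v1/projects/{project}"
        f"/locations/{location}/workspaces/{workspace_id}/invoke"
    )
```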

Leave the location at `global`. The location is separate from where inference runs, so for US-only inference, set `inference_geo: "us"` on each request, as described in [Data residency](https://platform.claude.com/docs/en/manage-claude/data-residency#inference-geo).
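
Because the setting is per request, it helps to apply it in one place. The following is a minimal sketch, assuming `inference_geo` is a top-level field of the Messages request body. The helper name `us_only` is hypothetical.

```python
import json


def us_only(params: dict) -> dict:
    """Hypothetical helper: copy the request parameters and request US-only inference."""
    # Assumption: inference_geo is a top-level request field.
    return {**params, "inference_geo": "us"}


body = us_only({
    "model": "claude-opus-5-6",
    "max_tokens": 1024,
    "messages": [{"role": "user", "content": "Hello, Claude"}],
})
print(json.dumps(body, indent=2))
```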

The `ant` CLI takes the same settings as flags:

* **Project ID:** `--google-cloud-project`
* **Workspace ID:** `--google-cloud-workspace-id`
* **Location:** `--google-cloud-location`
* **Base URL:** `--google-cloud-base-url`

The CLI uses Claude Models on Google Cloud (Anthropic managed) when at least one of the project, workspace ID, or location is set. Setting only `GOOGLE_CLOUD_PROJECT`, only the base URL, or only those two doesn’t switch the CLI to Claude Models on Google Cloud (Anthropic managed).
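
This rule can be sketched as a check over the flags and environment variables. The following is a minimal sketch, not the CLI’s implementation. It assumes a flag and its matching `ANTHROPIC_GOOGLE_CLOUD_*` variable count the same way, and the helper name `targets_google_cloud` is hypothetical.

```python
from typing import Mapping

# Assumption: each flag and its environment variable are equivalent triggers.
TRIGGERS = {
    "--google-cloud-project": "ANTHROPIC_GOOGLE_CLOUD_PROJECT",
    "--google-cloud-workspace-id": "ANTHROPIC_GOOGLE_CLOUD_WORKSPACE_ID",
    "--google-cloud-location": "ANTHROPIC_GOOGLE_CLOUD_LOCATION",
}


def targets_google_cloud(flags: Mapping[str, str], env: Mapping[str, str]) -> bool:
    """Hypothetical helper: True if the project, workspace ID, or location is set."""
    return any(flags.get(flag) or env.get(var) for flag, var in TRIGGERS.items())


# GOOGLE_CLOUD_PROJECT isn't a trigger.
print(targets_google_cloud({}, {"GOOGLE_CLOUD_PROJECT": "my-project-id"}))  # False
```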

## Authentication

Each request to Claude Models on Google Cloud (Anthropic managed) carries a Google OAuth 2.0 access token in an `Authorization: Bearer` header. The token has the `https://www.googleapis.com/auth/cloud-platform` scope.

Google Cloud handles access. Its gateway at `claude.googleapis.com` does the following for each request:

1. Checks your Google Cloud credentials.
2. Checks that the caller holds the IAM permission that the request needs. If the caller doesn’t, Google Cloud returns an HTTP 403 error.
3. Forwards the request to Anthropic. Anthropic validates the request.

To grant permissions, see [IAM roles](https://platform.claude.com/docs/en/build-with-claude/claude-models-on-google-cloud/anthropic-managed#iam-roles).

The SDK client gets the token from [Application Default Credentials](https://cloud.google.com/docs/authentication/application-default-credentials) (ADC). Any credential source that ADC supports works:

* **Local development:** Run `gcloud auth application-default login`.
* **On Google Cloud:** The client automatically uses the service account attached to the workload, for example on Compute Engine, GKE, or Cloud Run.
* **A service account key file:** Set `GOOGLE_APPLICATION_CREDENTIALS` to its path.
* **Workload Identity Federation and service account impersonation:** Configure them as you would for any Google Cloud API.

To check that ADC is working, run the following command. It prints an access token if ADC is set up:

```bash CLI
gcloud auth application-default print-access-token
```

Claude Models on Google Cloud (Anthropic managed) doesn’t use API keys. In the Claude Console, you can’t create API keys for the Anthropic organization that setup creates. The SDK client for Claude Models on Google Cloud (Anthropic managed) ignores these environment variables:

* `ANTHROPIC_API_KEY`
* `ANTHROPIC_AUTH_TOKEN`
* `ANTHROPIC_BASE_URL`

### Credential precedence

The SDK client for Claude Models on Google Cloud (Anthropic managed) checks for credentials in the following order. The client uses the first one it finds:

1. A token provider that you pass as `token_provider` (TypeScript: `bearerTokenProvider`; C#: `GoogleCloudClientOptions.TokenProvider`; Go: `TokenSource`; Java: `.bearerTokenSupplier()`; PHP: `tokenProvider`; Rust: `Auth::token_provider()`) when you create the client. The provider is a function or token source that returns an access token. The client asks it for a token on every request, so caching and refreshing the token are up to you.
2. A Google credentials object that you pass as `credentials` (TypeScript: `googleAuth`; C#: `GoogleCloudClientOptions.GoogleCredential`; Java: `.googleCredentials()`; PHP: `googleCredentials`; Ruby: `google_credentials`; Rust: `.auth(credentials)`) when you create the client. The Go SDK doesn’t have this option.
3. Application Default Credentials.

Go and Java differ from the other SDKs:

* **Go:** For option 1, the client takes an `oauth2.TokenSource`. It caches the token until the token expires.
* **Java:** Use `GoogleCloudBackend.fromEnv()` to read Application Default Credentials and the environment variables in [Project, location, and workspace resolution](https://platform.claude.com/docs/en/build-with-claude/claude-models-on-google-cloud/anthropic-managed#project-location-and-workspace-resolution).
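
Because the client calls your token provider on every request, a provider without a cache fetches a new token each time. The following minimal sketch caches the token and refreshes it shortly before it expires. It assumes that the provider is a callable that takes no arguments and returns a string, so check your SDK’s expected signature. `CachingTokenProvider`, its `fetch` callable, and the five-minute margin are hypothetical.

```python
import itertools
import threading
import time
from typing import Callable, Tuple


# Hypothetical class, not part of any SDK.
class CachingTokenProvider:
    def __init__(
        self,
        fetch: Callable[[], Tuple[str, float]],  # Returns (token, expiry as Unix time).
        margin_seconds: float = 300.0,  # Assumed refresh margin.
        clock: Callable[[], float] = time.time,
    ) -> None:
        self._fetch = fetch
        self._margin = margin_seconds
        self._clock = clock
        self._lock = threading.Lock()
        self._token = ""
        self._expires_at = float("-inf")  # Forces a fetch on the first call.

    def __call__(self) -> str:
        # The lock keeps concurrent requests from refreshing at the same time.
        with self._lock:
            if self._clock() >= self._expires_at - self._margin:
                self._token, self._expires_at = self._fetch()
            return self._token


# A fake fetch function that issues numbered tokens valid for one hour.
counter = itertools.count(1)
provider = CachingTokenProvider(lambda: (f"token-{next(counter)}", time.time() + 3600))
print(provider())  # token-1
print(provider())  # token-1
```

The margin keeps the client from sending a token that expires while the request is in flight.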

The client has no environment variable of its own for the credential. Use ADC’s `GOOGLE_APPLICATION_CREDENTIALS` instead.

If your requests go through a proxy that attaches the token for you, set `skip_auth` (TypeScript, PHP: `skipAuth`; Go: `SkipAuth`; Java: `.skipAuth()`; C#: `GoogleCloudClientOptions.SkipAuth`; Rust: `.auth(Auth::None)`). The client then sends no `Authorization` header. You can’t combine this setting with the preceding credential options.
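
The precedence order and the `skip_auth` restriction can be sketched as a single decision. The `credential_source` function, its return values, and the `ValueError` it raises are hypothetical. The SDKs might report the conflict in a different way.

```python
# Hypothetical model of the precedence rules, not SDK source code.
def credential_source(token_provider=None, credentials=None, skip_auth=False) -> str:
    if skip_auth:
        # Assumption: the conflict applies to credentials that you pass explicitly.
        if token_provider is not None or credentials is not None:
            raise ValueError("skip_auth can't be combined with other credentials")
        return "none"  # No Authorization header is sent.
    if token_provider is not None:
        return "token_provider"
    if credentials is not None:
        return "credentials"
    return "adc"  # Fall back to Application Default Credentials.


print(credential_source(token_provider=lambda: "t", credentials=object()))  # token_provider
print(credential_source())  # adc
```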

When the `ant` CLI uses Claude Models on Google Cloud (Anthropic managed), it always gets the token from Application Default Credentials. It takes no token provider, credentials object, or setting to skip authentication.

Before you use `ant` with Claude Models on Google Cloud (Anthropic managed), make sure none of these is set:

* An API key

* An authentication token

* A [configuration profile](https://platform.claude.com/docs/en/manage-claude/wif-reference#profile-configuration-file) named by `--profile` or `ANTHROPIC_PROFILE`

* Any of Anthropic’s federation variables:

  * `ANTHROPIC_FEDERATION_RULE_ID`
  * `ANTHROPIC_ORGANIZATION_ID`
  * `ANTHROPIC_SERVICE_ACCOUNT_ID`
  * `ANTHROPIC_IDENTITY_TOKEN`
  * `ANTHROPIC_IDENTITY_TOKEN_FILE`

If one is set, the CLI can use it instead of the Google Cloud settings from [Find your workspace ID](https://platform.claude.com/docs/en/build-with-claude/claude-models-on-google-cloud/anthropic-managed#find-your-workspace-id). The CLI can also stop with an error. For example, it stops if only some of the federation variables are set or the profile doesn’t exist. When more than one credential is set, the CLI prints a note naming the one it uses.

Also leave `ANTHROPIC_WORKSPACE_ID` and the `--workspace-id` flag unset. If either is set, the CLI sends its value as an `anthropic-workspace-id` header, and requests to Claude Models on Google Cloud (Anthropic managed) must not carry that header. Set the workspace with `--google-cloud-workspace-id` or `ANTHROPIC_GOOGLE_CLOUD_WORKSPACE_ID` instead.

Like the SDK client, the CLI doesn’t send requests for Claude Models on Google Cloud (Anthropic managed) to `--base-url` or `ANTHROPIC_BASE_URL`.
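
A short check before you run `ant` can catch these variables. The following minimal sketch lists the ones that are set. It assumes that the CLI reads the API key from `ANTHROPIC_API_KEY` and the authentication token from `ANTHROPIC_AUTH_TOKEN`. The `conflicting_variables` helper is hypothetical. It checks only the environment, so it doesn’t see flags such as `--profile` or `--workspace-id`.

```python
import os
from typing import List, Mapping

CONFLICTING = (
    "ANTHROPIC_API_KEY",  # Assumed variable for the API key.
    "ANTHROPIC_AUTH_TOKEN",  # Assumed variable for the authentication token.
    "ANTHROPIC_PROFILE",
    "ANTHROPIC_FEDERATION_RULE_ID",
    "ANTHROPIC_ORGANIZATION_ID",
    "ANTHROPIC_SERVICE_ACCOUNT_ID",
    "ANTHROPIC_IDENTITY_TOKEN",
    "ANTHROPIC_IDENTITY_TOKEN_FILE",
    "ANTHROPIC_WORKSPACE_ID",
)


# Hypothetical helper. Returns the names that are present, even if empty.
def conflicting_variables(env: Mapping[str, str]) -> List[str]:
    return [name for name in CONFLICTING if name in env]


# Print names only, so that no secret values reach the terminal.
for name in conflicting_variables(os.environ):
    print(f"Unset {name} before you run ant")
```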

## Feature support

The following sections list features that are available on Claude Models on Google Cloud (Anthropic managed):

* **[Messages API features](https://platform.claude.com/docs/en/build-with-claude/claude-models-on-google-cloud/anthropic-managed#messages-api-features):** Model capabilities, tools, context management, files, and skills
* **[Claude Managed Agents features](https://platform.claude.com/docs/en/build-with-claude/claude-models-on-google-cloud/anthropic-managed#claude-managed-agents):** Agents, sessions, sandboxes, and scheduled deployments
* **[Claude Code](https://platform.claude.com/docs/en/build-with-claude/claude-models-on-google-cloud/anthropic-managed#claude-code):** Setup and feature availability
* **[Administration and compliance](https://platform.claude.com/docs/en/build-with-claude/claude-models-on-google-cloud/anthropic-managed#administration-and-compliance):** Workspaces, user profiles, reporting and compliance APIs, encryption keys, and data handling options

For features that aren’t supported, see the [Features not supported](https://platform.claude.com/docs/en/build-with-claude/claude-models-on-google-cloud/anthropic-managed#features-not-supported) section. If none of these sections lists a feature that you need, ask your Anthropic account representative whether it’s available.

To check which models support a feature, see the **Availability** section of the feature’s page.

### Messages API features

The [Messages API](https://platform.claude.com/docs/en/api/messages/create), the [Models API](https://platform.claude.com/docs/en/api/models/list), and the following features are available on Claude Models on Google Cloud (Anthropic managed):

* [Advisor tool](https://platform.claude.com/docs/en/agents-and-tools/tool-use/advisor-tool) (Beta)
* [Agent Skills](https://platform.claude.com/docs/en/agents-and-tools/agent-skills/overview)
  * [Custom Skills](https://platform.claude.com/docs/en/build-with-claude/skills-guide#managing-custom-skills)
  * [Pre-built Agent Skills](https://platform.claude.com/docs/en/agents-and-tools/agent-skills/overview#pre-built-agent-skills)
* [Bash tool](https://platform.claude.com/docs/en/agents-and-tools/tool-use/bash-tool)
* [Batch processing](https://platform.claude.com/docs/en/build-with-claude/batch-processing)
* [Browser and computer use SDK toolsets](https://platform.claude.com/docs/en/agents-and-tools/tool-use/browser-use-sdk) (Beta)
* [Browser use tool](https://platform.claude.com/docs/en/agents-and-tools/tool-use/browser-use-tool)
* [Citations](https://platform.claude.com/docs/en/build-with-claude/citations)
* [Classifier refusals](https://platform.claude.com/docs/en/build-with-claude/refusals-and-fallback)
  * [Client-side fallback](https://platform.claude.com/docs/en/build-with-claude/refusals-and-fallback/client-side-fallback) (Beta)
  * [Fallback credit](https://platform.claude.com/docs/en/build-with-claude/fallback-credit) (Beta)
  * [Server-side fallback](https://platform.claude.com/docs/en/build-with-claude/refusals-and-fallback/server-side-fallback) (Beta)
* [Code execution tool](https://platform.claude.com/docs/en/agents-and-tools/tool-use/code-execution-tool)
* [Computer use tool](https://platform.claude.com/docs/en/agents-and-tools/tool-use/computer-use-tool)
* [Context editing](https://platform.claude.com/docs/en/build-with-claude/context-editing) (Beta)
* [Custom tools](https://platform.claude.com/docs/en/agents-and-tools/tool-use/define-tools)
  * [Async tools](https://platform.claude.com/docs/en/agents-and-tools/tool-use/async-tools)
* [Data residency](https://platform.claude.com/docs/en/manage-claude/data-residency)
* [Effort](https://platform.claude.com/docs/en/build-with-claude/effort)
  * [Per-message effort](https://platform.claude.com/docs/en/build-with-claude/effort-per-message) (Beta)
* [Enterprise Frontier Safeguards](https://platform.claude.com/docs/en/manage-claude/enterprise-frontier-safeguards/overview) (Beta)
  * [Enterprise Frontier Safeguards for customer traffic](https://platform.claude.com/docs/en/manage-claude/enterprise-frontier-safeguards/platforms) (Beta)
  * [Safety Cases API](https://platform.claude.com/docs/en/manage-claude/enterprise-frontier-safeguards/safety-cases-api) (Beta)
* [Fast mode](https://platform.claude.com/docs/en/build-with-claude/fast-mode)
* [Files API](https://platform.claude.com/docs/en/build-with-claude/files)
* [Forced tool use](https://platform.claude.com/docs/en/agents-and-tools/tool-use/define-tools#forcing-tool-use)
* [MCP connector](https://platform.claude.com/docs/en/agents-and-tools/mcp-connector) (Beta)
  * [Client-side MCP helpers](https://platform.claude.com/docs/en/agents-and-tools/mcp-connector#client-side-mcp-helpers) (Beta)
* [Memory tool](https://platform.claude.com/docs/en/agents-and-tools/tool-use/memory-tool)
  * [Memory tool helpers](https://platform.claude.com/docs/en/agents-and-tools/tool-use/memory-tool#implement-the-memory-handler) (Beta)
* [Message streaming](https://platform.claude.com/docs/en/build-with-claude/streaming)
  * [Fine-grained tool streaming](https://platform.claude.com/docs/en/agents-and-tools/tool-use/fine-grained-tool-streaming)
* [Message threads](https://platform.claude.com/docs/en/build-with-claude/message-threads) (Beta)
* [Mid-conversation system messages](https://platform.claude.com/docs/en/build-with-claude/mid-conversation-system-messages)
  * [Mid-conversation tool changes](https://platform.claude.com/docs/en/build-with-claude/mid-conversation-system-messages#mid-conversation-tool-changes) (Beta)
  * [Turn-scoped system messages](https://platform.claude.com/docs/en/build-with-claude/mid-conversation-system-messages#turn-scoped-system-messages) (Beta)
* [Multilingual support](https://platform.claude.com/docs/en/build-with-claude/multilingual-support)
* [On-demand compaction](https://platform.claude.com/docs/en/build-with-claude/compaction-on-demand) (Beta)
  * [Tool runner compaction helper](https://platform.claude.com/docs/en/build-with-claude/compaction-on-demand#compact-in-a-loop) (Beta)
* [OpenTelemetry](https://platform.claude.com/docs/en/manage-claude/opentelemetry)
  * [API tracing](https://platform.claude.com/docs/en/manage-claude/opentelemetry/api)
  * [SDK tracing](https://platform.claude.com/docs/en/manage-claude/opentelemetry/sdk)
* [Parallel tool use](https://platform.claude.com/docs/en/agents-and-tools/tool-use/parallel-tool-use)
* [PDF support](https://platform.claude.com/docs/en/build-with-claude/pdf-support)
* [Programmatic tool calling](https://platform.claude.com/docs/en/agents-and-tools/tool-use/programmatic-tool-calling)
* [Prompt caching](https://platform.claude.com/docs/en/build-with-claude/prompt-caching)
  * [1-hour duration](https://platform.claude.com/docs/en/build-with-claude/prompt-caching#1-hour-cache-duration)
  * [5-minute duration (default)](https://platform.claude.com/docs/en/build-with-claude/prompt-caching#how-prompt-caching-works)
  * [Automatic caching](https://platform.claude.com/docs/en/build-with-claude/prompt-caching#automatic-caching)
  * [Cache diagnostics](https://platform.claude.com/docs/en/build-with-claude/cache-diagnostics)
  * [Explicit cache breakpoints](https://platform.claude.com/docs/en/build-with-claude/prompt-caching#explicit-cache-breakpoints)
* [Resumable Messages](https://platform.claude.com/docs/en/build-with-claude/resumption) (Beta)
* [SDK middleware](https://platform.claude.com/docs/en/cli-sdks-libraries/middleware)
* [Search results](https://platform.claude.com/docs/en/build-with-claude/search-results)
* [Streaming refusals](https://platform.claude.com/docs/en/test-and-evaluate/strengthen-guardrails/handle-streaming-refusals)
* [Structured outputs](https://platform.claude.com/docs/en/build-with-claude/structured-outputs)
  * [Strict tool use](https://platform.claude.com/docs/en/agents-and-tools/tool-use/strict-tool-use)
  * [Typed structured output helpers](https://platform.claude.com/docs/en/build-with-claude/structured-outputs#usage)
* [Task budgets](https://platform.claude.com/docs/en/build-with-claude/task-budgets) (Beta)
* [Text editor tool](https://platform.claude.com/docs/en/agents-and-tools/tool-use/text-editor-tool)
* [Thinking](https://platform.claude.com/docs/en/build-with-claude/thinking)
  * [Adaptive thinking](https://platform.claude.com/docs/en/build-with-claude/thinking/adaptive)
  * [Extended thinking](https://platform.claude.com/docs/en/build-with-claude/extended-thinking)
  * [Interleaved thinking](https://platform.claude.com/docs/en/build-with-claude/thinking/interleaved)
  * [Preserved thinking](https://platform.claude.com/docs/en/build-with-claude/preserved-thinking)
  * [Progress updates](https://platform.claude.com/docs/en/build-with-claude/thinking/progress-updates) (Beta)
  * [Thinking titles](https://platform.claude.com/docs/en/build-with-claude/thinking/titles) (Beta)
  * [Turning off thinking](https://platform.claude.com/docs/en/build-with-claude/thinking/turn-off)
* [Threshold compaction](https://platform.claude.com/docs/en/build-with-claude/compaction-threshold) (Beta)
* [Token counting](https://platform.claude.com/docs/en/build-with-claude/token-counting)
* [Tool runner](https://platform.claude.com/docs/en/agents-and-tools/tool-use/tool-runner) (Beta)
* [Tool search tool](https://platform.claude.com/docs/en/agents-and-tools/tool-use/tool-search-tool)
* [Vision (images)](https://platform.claude.com/docs/en/build-with-claude/vision)
* [Web domain restrictions](https://platform.claude.com/docs/en/managed-agents/tools-web-restrictions)
* [Web fetch tool](https://platform.claude.com/docs/en/agents-and-tools/tool-use/web-fetch-tool)
  * [Dynamic filtering](https://platform.claude.com/docs/en/agents-and-tools/tool-use/web-fetch-tool#dynamic-filtering)
* [Web search tool](https://platform.claude.com/docs/en/agents-and-tools/tool-use/web-search-tool)
  * [Dynamic filtering](https://platform.claude.com/docs/en/agents-and-tools/tool-use/web-search-tool#dynamic-filtering)

### Claude Managed Agents

[Claude Managed Agents](https://platform.claude.com/docs/en/managed-agents/overview) is available through Claude Models on Google Cloud (Anthropic managed), including [sessions](https://platform.claude.com/docs/en/managed-agents/sessions) and the following features:

* [Agent configurations](https://platform.claude.com/docs/en/managed-agents/agent-setup) (Beta)
* [Async tools in Claude Managed Agents](https://platform.claude.com/docs/en/managed-agents/async-tools) (Beta)
* [Cloud sandboxes](https://platform.claude.com/docs/en/managed-agents/environments) (Beta)
* [Event deltas](https://platform.claude.com/docs/en/managed-agents/event-deltas) (Beta)
* [GitHub access](https://platform.claude.com/docs/en/managed-agents/github) (Beta)
* [Memory stores](https://platform.claude.com/docs/en/managed-agents/memory) (Beta)
* [Multiagent orchestration](https://platform.claude.com/docs/en/managed-agents/multiagent-orchestration) (Beta)
  * [Dynamic workflows](https://platform.claude.com/docs/en/managed-agents/workflow-runs) (Beta)
  * [Session threads](https://platform.claude.com/docs/en/managed-agents/session-threads) (Beta)
* [Outcomes](https://platform.claude.com/docs/en/managed-agents/define-outcomes) (Beta)
* [Permission policies](https://platform.claude.com/docs/en/managed-agents/permission-policies) (Beta)
* [Scheduled deployments](https://platform.claude.com/docs/en/managed-agents/scheduled-deployments) (Beta)
* [Self-hosted sandboxes](https://platform.claude.com/docs/en/managed-agents/self-hosted-sandboxes) (Beta)
* [Session budgets](https://platform.claude.com/docs/en/managed-agents/budgets) (Beta)
* [Vaults](https://platform.claude.com/docs/en/managed-agents/vaults) (Beta)

Some [Messages API features](https://platform.claude.com/docs/en/build-with-claude/claude-models-on-google-cloud/anthropic-managed#messages-api-features), such as the Files API and the MCP connector, also work with Claude Managed Agents. For details, see the **Availability** section of the feature’s page.

If you plan to use self-hosted sandboxes, read the entries on memory stores and workers in the [Features not supported](https://platform.claude.com/docs/en/build-with-claude/claude-models-on-google-cloud/anthropic-managed#features-not-supported) section.

#### When you revoke access

Access is checked when a session or a deployment is created, not while it runs:

* **Running sessions keep running.** If you revoke Google Cloud access from the identity that created a session, the session doesn’t stop.
* **Scheduled deployments keep running.** A deployment doesn’t re-check its creator’s access on each scheduled run. To stop it, pause, update, or archive it.

To stop a running session, follow these steps:

1. Send the session a [`user.interrupt` event](https://platform.claude.com/docs/en/managed-agents/events-and-streaming#interrupt-the-agent). Don’t send a `user.message` event after it.
2. Wait until the session’s status is `idle`.
3. If you no longer need the session, archive or delete it.
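
These steps can be sketched as an interrupt followed by a polling loop. The `send_event`, `get_status`, and `archive` callables are hypothetical stand-ins for your own API calls. The event payload shape, the polling interval, and the timeout are assumptions.

```python
import time
from typing import Callable, Optional


# Hypothetical helper. Pass callables that wrap your own API calls.
def stop_session(
    session_id: str,
    send_event: Callable[[str, dict], None],
    get_status: Callable[[str], str],
    archive: Optional[Callable[[str], None]] = None,
    poll_seconds: float = 2.0,  # Assumed polling interval.
    timeout_seconds: float = 120.0,  # Assumed timeout.
) -> None:
    # Assumed payload shape. The interrupt is the only event this function sends.
    send_event(session_id, {"type": "user.interrupt"})

    deadline = time.monotonic() + timeout_seconds
    while get_status(session_id) != "idle":
        if time.monotonic() >= deadline:
            raise TimeoutError(f"Session {session_id} did not become idle")
        time.sleep(poll_seconds)

    # Archive only after the session is idle, and only if the caller asked for it.
    if archive is not None:
        archive(session_id)


# Fake callables show the order of operations.
calls = []
statuses = iter(["running", "idle"])
stop_session(
    "example-session",
    send_event=lambda sid, event: calls.append(event["type"]),
    get_status=lambda sid: next(statuses),
    archive=lambda sid: calls.append("archive"),
    poll_seconds=0,
)
print(calls)  # ['user.interrupt', 'archive']
```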

When you remove a user or rotate a service account, review the sessions and deployments that identity created.

### Claude Code

You can use Claude Code with your Google Cloud project. For setup steps and feature availability, see [Claude Code with Claude Models on Google Cloud (Anthropic managed)](https://code.claude.com/docs/en/claude-models-on-google-cloud-anthropic-managed).

### Administration and compliance

The following are also available on Claude Models on Google Cloud (Anthropic managed):

* [Workspaces](https://platform.claude.com/docs/en/build-with-claude/claude-models-on-google-cloud/anthropic-managed#workspaces), in the Claude Console and through the [Admin API](https://platform.claude.com/docs/en/manage-claude/admin-api#cloud-platforms)
* [User profiles for end-customer attribution](https://platform.claude.com/docs/en/manage-claude/user-profiles)
* [Usage and Cost Analytics API](https://platform.claude.com/docs/en/manage-claude/usage-cost-analytics-api) (beta)
* [Usage and Cost API](https://platform.claude.com/docs/en/manage-claude/usage-cost-api) (legacy), usage endpoint only
* [Rate Limits API](https://platform.claude.com/docs/en/manage-claude/rate-limits-api), for reading limits
* [Organization and workspace spend limits](https://platform.claude.com/docs/en/build-with-claude/claude-models-on-google-cloud/anthropic-managed#spend-limits) in the Claude Console
* [Compliance API setting](https://platform.claude.com/docs/en/build-with-claude/claude-models-on-google-cloud/anthropic-managed#compliance-api) in the Claude Console
* [Activity Feed](https://platform.claude.com/docs/en/manage-claude/compliance-activity-feed) through the API (see [Set up the Compliance API](https://platform.claude.com/docs/en/manage-claude/compliance-api-access))
* [Safety Cases API](https://platform.claude.com/docs/en/manage-claude/enterprise-frontier-safeguards/safety-cases-api?cloud=gcp#get-access) (beta)
* [Customer-managed encryption keys](https://platform.claude.com/docs/en/manage-claude/cmek) (CMEK), with Google Cloud KMS keys
* [Zero data retention](https://platform.claude.com/docs/en/build-with-claude/claude-models-on-google-cloud/anthropic-managed#data-retention) (ZDR), on request
* [HIPAA readiness](https://platform.claude.com/docs/en/build-with-claude/claude-models-on-google-cloud/anthropic-managed#hipaa-readiness)

The workspace, usage, cost, and rate limit endpoints, the Activity Feed, and the Safety Cases API use the [base URL without the workspace](https://platform.claude.com/docs/en/build-with-claude/claude-models-on-google-cloud/anthropic-managed#making-requests). Of the three predefined [IAM roles](https://platform.claude.com/docs/en/build-with-claude/claude-models-on-google-cloud/anthropic-managed#iam-roles), only `roles/claude.admin` allows the usage, cost, and Safety Cases API calls.

#### Compliance API

While the [Compliance API](https://platform.claude.com/docs/en/manage-claude/compliance-api) is off, it doesn’t record activity events, and you can’t recover the events from that period later. For what else the setting changes, see [Set up the Compliance API](https://platform.claude.com/docs/en/manage-claude/compliance-api-access).

To change the Compliance API setting for the Anthropic organization that setup creates, follow these steps:

1. [Open the Claude Console](https://platform.claude.com/docs/en/build-with-claude/claude-models-on-google-cloud/anthropic-managed#using-the-claude-console).
2. Go to [Compliance in the Claude Console](https://platform.claude.com/data-controls/compliance) (`platform.claude.com/data-controls/compliance`).
3. Use the **Compliance API** toggle.

#### Customer-managed encryption keys

To use your own Google Cloud KMS key with the Anthropic organization that setup creates, follow these steps:

1. Contact your Anthropic account representative to turn on CMEK for the organization. For details, see [Who can use CMEK](https://platform.claude.com/docs/en/manage-claude/cmek#availability).
2. [Open the Claude Console](https://platform.claude.com/docs/en/build-with-claude/claude-models-on-google-cloud/anthropic-managed#using-the-claude-console).
3. Follow [Set up CMEK with Google Cloud KMS](https://platform.claude.com/docs/en/manage-claude/cmek-google-cloud-kms) to create, add, verify, and attach the key. For the steps in the Claude Console, use that page’s **Claude Platform** tab.

#### HIPAA readiness

HIPAA readiness is available on Claude Models on Google Cloud (Anthropic managed). To enable it in the Claude Console, you need the following:

* **Negotiated pricing:** Your organization needs active negotiated pricing with Anthropic. After your pricing takes effect, the **HIPAA compliance** card in the Claude Console can take a day or more to appear.
* **An organization without ZDR:** If your organization has a zero data retention (ZDR) arrangement, set up a separate organization in another Google Cloud project. The separate organization also needs active negotiated pricing with Anthropic.
* **The `roles/claude.admin` role:** [Open the Claude Console](https://platform.claude.com/docs/en/build-with-claude/claude-models-on-google-cloud/anthropic-managed#using-the-claude-console) with this role.

If your organization doesn’t meet these requirements or the **HIPAA compliance** card still doesn’t appear, contact your Anthropic account representative or the [Anthropic sales team](https://claude.com/contact-sales).

HIPAA readiness applies to your whole organization, and it doesn’t carry over from another Anthropic organization. Before you enable it, check the [feature eligibility table](https://platform.claude.com/docs/en/manage-claude/api-and-data-retention#feature-eligibility) and [What HIPAA readiness does not cover](https://platform.claude.com/docs/en/manage-claude/api-and-data-retention#what-hipaa-readiness-does-not-cover). For requirements, covered features, and what to confirm with your Anthropic account representative, see the [HIPAA Implementation Guide](https://trust.anthropic.com/resources).

<Warning>
  After you enable HIPAA readiness for your organization, the configuration is permanent. An administrator can’t disable it.
</Warning>

To accept Anthropic’s Business Associate Agreement (BAA), follow the steps in [Enable in the Console (standard BAA)](https://platform.claude.com/docs/en/manage-claude/api-and-data-retention#enable-in-the-console-standard-baa).

When you accept, Anthropic emails a record of your acceptance to the email address entered during [account setup](https://platform.claude.com/docs/en/build-with-claude/claude-models-on-google-cloud/anthropic-managed#set-up-your-account). Keep the following in mind:

* **A copy for a second address:** Before you accept, you can enter one more address in the same domain as the account setup address. If the account setup address uses a public email provider, you can’t add a second address.
* **Customer-managed encryption keys:** If any workspace has a [customer-managed encryption key](https://platform.claude.com/docs/en/manage-claude/cmek), Anthropic might not email the record. After you accept, download the BAA from the card instead.

### Access to beta features

Some beta features are open only to selected organizations. To use one, the Anthropic organization that setup creates needs its own access.

### Features not supported

The following aren’t supported on Claude Models on Google Cloud (Anthropic managed):

* **API keys, including Admin API keys:** Authenticate with [Google Cloud credentials](https://platform.claude.com/docs/en/build-with-claude/claude-models-on-google-cloud/anthropic-managed#authentication) instead.
* **Signing in with Claude (beta):** To support [signing in with Claude](https://platform.claude.com/docs/en/manage-claude/oauth-apps/sign-in-with-claude), create your app in an organization on the first-party Claude API instead.
* **MCP tunnels:** [MCP tunnels](https://platform.claude.com/docs/en/agents-and-tools/mcp-tunnels/overview) aren’t available on Claude Models on Google Cloud (Anthropic managed).
* **[Memory stores in self-hosted sandboxes](https://platform.claude.com/docs/en/managed-agents/self-hosted-sandboxes-memory):** On Claude Models on Google Cloud (Anthropic managed), memory stores aren’t supported in self-hosted sandboxes. To use them, run the session in a [cloud environment](https://platform.claude.com/docs/en/managed-agents/environments).
* **Pre-built self-hosted sandbox workers:** The [self-hosted workers](https://platform.claude.com/docs/en/managed-agents/self-hosted-sandboxes-workers) in the `ant` CLI and in the Python, TypeScript, and Go SDKs don’t support Claude Models on Google Cloud (Anthropic managed). Instead, implement your own worker that calls the [Environments Work endpoints](https://platform.claude.com/docs/en/api/beta/environments/work) directly. For the roles and permissions your worker needs, see [IAM permissions for environments](https://platform.claude.com/docs/en/api/claude-models-on-google-cloud-anthropic-managed-iam-permissions#environments).
* **Linked billing (beta):** [Linked billing](https://platform.claude.com/docs/en/manage-claude/oauth-apps/linked-billing) isn’t available on Claude Models on Google Cloud (Anthropic managed).
* **Workload authorization grants (beta):** [Workload authorization grants](https://platform.claude.com/docs/en/managed-agents/workload-authorization-grants) aren’t available on Claude Models on Google Cloud (Anthropic managed).

### Context window

Context window sizes on Claude Models on Google Cloud (Anthropic managed) are the same as on the Claude API. For each model’s limit, see [Context windows](https://platform.claude.com/docs/en/build-with-claude/context-windows).

## Billing, rate limits, and logging

### Rate limits

Anthropic manages rate limits for Claude Models on Google Cloud (Anthropic managed). For how rate limits are measured and reported, see [Rate limits](https://platform.claude.com/docs/en/api/rate-limits).

Claude Models on Google Cloud (Anthropic managed) is also subject to [ramp limits](https://platform.claude.com/docs/en/api/rate-limits#ramp-limits), which cap how fast your Anthropic organization’s token usage on a model can grow.

To see your organization’s rate limits, [open the Claude Console](https://platform.claude.com/docs/en/build-with-claude/claude-models-on-google-cloud/anthropic-managed#using-the-claude-console) and go to [Rate limits in the Claude Console](https://platform.claude.com/spending/rate-limits) (`platform.claude.com/spending/rate-limits`). The badge on that page shows **Custom tier** for every organization on Claude Models on Google Cloud (Anthropic managed), whatever its [usage tier](https://platform.claude.com/docs/en/api/rate-limits#about-rate-limits).

To read your limits from code, use the [Rate Limits API](https://platform.claude.com/docs/en/manage-claude/rate-limits-api).

To request higher limits, use the form in the Claude Console:

1. On the **Rate limits** page, click **Request higher limits**.

   <Frame caption="The button is at the top right of the Rate limits page.">
     ![Header of the Rate limits page in the Claude Console, with a Custom tier badge and the Request higher limits button.](https://platform.claude.com/docs/images/rate-limits/request-higher-limits-button.png)
   </Frame>

2. Fill in every field. Rough estimates are fine for the numbers:

   * In **Which models?**, choose the models that need higher limits.
   * Under **Peak tokens per minute**, enter your peak **Input** and **Output** tokens (not daily totals). In **Input**, leave out tokens read from the cache. For most models, they don’t count toward input-token limits (see [Cache-aware ITPM](https://platform.claude.com/docs/en/api/rate-limits#cache-aware-itpm)). The numbers apply to each model you chose. If a model needs different numbers, add them in the next field.
   * In **What are you building, and why do you need higher limits?**, describe your use case and the reason you need higher limits. If you need a higher [monthly spend cap](https://platform.claude.com/docs/en/api/rate-limits#spend-limits), say so here.
   * In **Expected monthly spend**, enter a whole number of US dollars.
   * In **Contact email**, enter one email address for the reply.

   <Frame caption="The form, with an example request.">
     ![Request higher limits form with fields for models, peak tokens per minute, reason, monthly spend, and contact email.](https://platform.claude.com/docs/images/rate-limits/request-higher-limits-form.png)
   </Frame>

3. Click **Send request**.

Anthropic Support reviews your request and replies to the contact email address. Your organization can send one request every 24 hours.
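
To estimate the **Peak tokens per minute** values, you can group your own request logs by minute. The following minimal sketch assumes that each log entry holds a Unix timestamp and the `usage` object from a Messages API response for one model. It adds uncached input tokens and tokens written to the cache, and leaves out tokens read from the cache. The `peak_tokens_per_minute` helper, the fixed one-minute buckets, and the sample numbers are hypothetical.

```python
from collections import defaultdict
from typing import Iterable, Mapping, Tuple


# Hypothetical helper. Run it once per model.
def peak_tokens_per_minute(
    log: Iterable[Tuple[float, Mapping[str, int]]],
) -> Tuple[int, int]:
    input_by_minute = defaultdict(int)
    output_by_minute = defaultdict(int)
    for timestamp, usage in log:
        minute = int(timestamp // 60)  # Assumption: fixed one-minute buckets.
        # cache_read_input_tokens is left out on purpose.
        input_by_minute[minute] += usage.get("input_tokens", 0)
        input_by_minute[minute] += usage.get("cache_creation_input_tokens", 0)
        output_by_minute[minute] += usage.get("output_tokens", 0)
    # The input and output peaks can fall in different minutes.
    return (
        max(input_by_minute.values(), default=0),
        max(output_by_minute.values(), default=0),
    )


# Illustrative numbers only.
sample_log = [
    (0, {"input_tokens": 1000, "cache_creation_input_tokens": 500,
         "cache_read_input_tokens": 8000, "output_tokens": 200}),
    (30, {"input_tokens": 2000, "output_tokens": 300}),
    (70, {"input_tokens": 1200, "cache_read_input_tokens": 9000, "output_tokens": 900}),
]
print(peak_tokens_per_minute(sample_log))  # (3500, 900)
```

Fixed buckets can understate a burst that spans two minutes, so treat the result as a rough estimate.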

Your organization can’t use the form if it has HIPAA readiness enabled, a zero data retention (ZDR) arrangement, or [customer-managed encryption keys (CMEK) turned on](https://platform.claude.com/docs/en/manage-claude/cmek#availability). In these cases, the page shows **Contact sales**, or the form shows an error when you send the request. Contact your Anthropic account representative or [contact sales](https://claude.com/contact-sales) instead.

Organizations that can use the form can also contact their account representative or sales.

### Billing

Claude Models on Google Cloud (Anthropic managed) bills through Google Cloud Marketplace. Anthropic meters your usage and reports it to Google Cloud in Claude Consumption Units. One Claude Consumption Unit is $0.01 USD. The charges appear on your Google Cloud bill, and Anthropic doesn’t send a separate invoice.
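
To compare the units on your bill with dollar amounts, multiply by the unit value. The following minimal sketch does that conversion. The helper name and the sample quantity are hypothetical, and the sketch ignores taxes and any other adjustments on your bill.

```python
from decimal import Decimal

USD_PER_UNIT = Decimal("0.01")  # One Claude Consumption Unit.


# Hypothetical helper. Decimal avoids binary floating-point rounding.
def units_to_usd(units: int) -> Decimal:
    return Decimal(units) * USD_PER_UNIT


print(units_to_usd(125_000))  # 1250.00
```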

View usage and cost data on the **Usage** and **Cost** pages in the [Claude Console](https://platform.claude.com/docs/en/build-with-claude/claude-models-on-google-cloud/anthropic-managed#using-the-claude-console), or query it with the [Usage and Cost Analytics API](https://platform.claude.com/docs/en/manage-claude/usage-cost-analytics-api).

If you have a Google Cloud spend commitment, usage counts toward it the way other Marketplace purchases do.

### Spend limits

The Start, Build, and Scale usage tiers each carry a [monthly spend cap](https://platform.claude.com/docs/en/api/rate-limits#spend-limits). At the cap, API usage pauses until the next month, as [Reaching your spend cap](https://platform.claude.com/docs/en/api/rate-limits#reaching-your-spend-cap) describes. To raise the cap or restore access sooner, [request higher limits](https://platform.claude.com/docs/en/build-with-claude/claude-models-on-google-cloud/anthropic-managed#rate-limits).

To see your tier’s cap or set lower limits, [open the Claude Console](https://platform.claude.com/docs/en/build-with-claude/claude-models-on-google-cloud/anthropic-managed#using-the-claude-console) and go to [Spend limits in the Claude Console](https://platform.claude.com/spending/spend-limits) (`platform.claude.com/spending/spend-limits`). A limit needs at least one recipient for spend limit emails. If you haven’t added a recipient, the Claude Console asks for one. The limit to set depends on whose spend you want to restrict:

* **Your organization:** Set **Monthly spend limit**, as [Setting your own spend limit](https://platform.claude.com/docs/en/api/rate-limits#setting-your-own-spend-limit) describes. Until you set it, **Monthly spend limit** shows your tier’s cap, or **No limit set** if your tier has none.
* **One workspace:** Set a limit for any workspace except the Default Workspace, as [Setting workspace limits](https://platform.claude.com/docs/en/manage-claude/workspaces#setting-workspace-limits) describes.
* **One team:** Give the team [its own Google Cloud project](https://platform.claude.com/docs/en/build-with-claude/claude-models-on-google-cloud/anthropic-managed#workspaces) and set a limit for that project’s Anthropic organization. A workspace limit alone isn’t enough, because IAM roles granted on the project let the team use every workspace in it.

When you reach a limit you set, requests return the [spend limit error](https://platform.claude.com/docs/en/api/rate-limits#setting-your-own-spend-limit). Spend is counted at list prices, before discounts. Recent usage can take a few hours to count, so requests can keep succeeding for a while after you pass the cap or a limit. You pay for that usage too.
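
Because of list pricing and the counting delay, the limit to enter can differ from the amount you want to pay. The following sketch estimates one possible value. It assumes a single flat discount on all usage and a delay you estimate yourself. The function name and every number are hypothetical.

```python
from decimal import ROUND_DOWN, Decimal


def suggested_limit(
    budget: Decimal,
    discount: Decimal,
    peak_hourly_list_spend: Decimal,
    delay_hours: int,
) -> Decimal:
    """Hypothetical helper: estimate a list-price limit for a post-discount budget."""
    # Limits count list prices, so convert the budget back to list price.
    # Assumption: one flat discount rate applies to all usage.
    list_budget = budget / (1 - discount)
    # Reserve room for usage that succeeds before it counts toward the limit.
    # Assumption: delay_hours is your own estimate, not a documented value.
    headroom = peak_hourly_list_spend * delay_hours
    limit = max(list_budget - headroom, Decimal("0"))
    return limit.quantize(Decimal("0.01"), rounding=ROUND_DOWN)


# $8,000 budget, 20% discount, $50 per hour at peak, 4 hours of delay.
print(suggested_limit(Decimal("8000"), Decimal("0.20"), Decimal("50"), 4))  # 9800.00
```

The result is an estimate. A traffic spike above your assumed peak can still take you over budget.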

### Data retention

Anthropic is the data processor for Claude Models on Google Cloud (Anthropic managed). Some supporting services, such as Anthropic’s trust and safety systems, process data outside Google Cloud.

Claude Models on Google Cloud (Anthropic managed) follows the same [data retention policy](https://platform.claude.com/docs/en/manage-claude/api-and-data-retention) as the Claude API, including its model-specific requirements.

To request zero data retention (ZDR), contact your Anthropic account representative. A ZDR arrangement on another Anthropic organization doesn’t carry over to your organization for Claude Models on Google Cloud (Anthropic managed).

A ZDR arrangement might not apply to every model. [Covered Models](https://platform.claude.com/docs/en/manage-claude/api-and-data-retention#model-specific-data-retention-requirements), including Claude Opus 5.6, require 30-day data retention unless your organization qualifies to use them under ZDR. Ask your account representative whether you qualify. If you don’t qualify, keep workloads that need ZDR on a model without this requirement, or see the [other ways to use a Covered Model](https://platform.claude.com/docs/en/manage-claude/api-and-data-retention#model-specific-data-retention-requirements).

### Monitoring and logging

[Cloud Audit Logs](https://cloud.google.com/logging/docs/audit) records API activity for Claude Models on Google Cloud (Anthropic managed) in your project. The entries appear under the `claude.googleapis.com` service and cover only requests that pass through that service. The Admin Activity logs show when someone opens the Claude Console, but audit logs can miss what happens after that. To record changes made in the Claude Console, [turn on the Compliance API](https://platform.claude.com/docs/en/build-with-claude/claude-models-on-google-cloud/anthropic-managed#compliance-api) and read its [Activity Feed](https://platform.claude.com/docs/en/manage-claude/compliance-activity-feed).

Each API route belongs to one of two log types:

* **Data Access logs:** These cover most routes, including messages, batches, files, skills, models, and Claude Managed Agents resources such as credential vaults. These logs are off by default.
* **Admin Activity logs:** These cover the encryption key routes and some other [organization-level routes](https://platform.claude.com/docs/en/build-with-claude/claude-models-on-google-cloud/anthropic-managed#iam-roles) that the IAM permissions page doesn’t list. Admin Activity logs are always on.

To keep a record of requests, [turn on Data Access logs](https://docs.cloud.google.com/logging/docs/audit/configure-data-access) for `claude.googleapis.com` in your project’s audit log settings. Select all the Data Access log types, because different routes use different ones.
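
Audit log settings are stored in the `auditConfigs` field of the project’s IAM policy, so you can also make this change from a script. The following is a minimal sketch that adds all three Data Access log types to a policy. It assumes the policy is the JSON output of `gcloud projects get-iam-policy`. The function name and the sample policy are hypothetical.

```python
import copy
import json

SERVICE = "claude.googleapis.com"
# The three Data Access log types in Cloud Audit Logs.
DATA_ACCESS_TYPES = ("ADMIN_READ", "DATA_READ", "DATA_WRITE")


def enable_data_access_logs(policy: dict) -> dict:
    """Hypothetical helper: return a copy of the policy with all types enabled."""
    # Copy the whole policy so bindings and etag are preserved.
    updated = copy.deepcopy(policy)
    configs = updated.setdefault("auditConfigs", [])

    # Reuse the entry for this service if there is one.
    config = next((c for c in configs if c.get("service") == SERVICE), None)
    if config is None:
        config = {"service": SERVICE}
        configs.append(config)

    # Add only missing types, so existing entries and exemptions stay unchanged.
    log_configs = config.setdefault("auditLogConfigs", [])
    enabled = {entry.get("logType") for entry in log_configs}
    for log_type in DATA_ACCESS_TYPES:
        if log_type not in enabled:
            log_configs.append({"logType": log_type})
    return updated


# Placeholder policy. In practice, load the file you exported with gcloud.
sample_policy = {"bindings": [], "etag": "PLACEHOLDER", "version": 1}
print(json.dumps(enable_data_access_logs(sample_policy), indent=2))
```

Export the policy with `gcloud projects get-iam-policy MY_PROJECT_ID --format=json`, and apply the updated file with `gcloud projects set-iam-policy MY_PROJECT_ID policy.json`. Review the file first, because applying it also replaces the project’s role bindings with the ones in the file.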

For audit log types by route, see [IAM permissions for Claude Models on Google Cloud (Anthropic managed)](https://platform.claude.com/docs/en/api/claude-models-on-google-cloud-anthropic-managed-iam-permissions).
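
To read the entries for one log type, filter on the log name and the service name. The following sketch builds a `gcloud logging read` command. It assumes the entries use the standard Cloud Audit Logs log names and `protoPayload.serviceName` field. The function name and dictionary keys are hypothetical.

```python
import shlex

SERVICE = "claude.googleapis.com"
# Standard audit log IDs. The slash is URL-encoded as %2F in log names.
LOG_IDS = {
    "data_access": "cloudaudit.googleapis.com%2Fdata_access",
    "admin_activity": "cloudaudit.googleapis.com%2Factivity",
}


def audit_log_filter(project_id: str, log_type: str) -> str:
    """Hypothetical helper: build a Cloud Logging filter for one log type."""
    log_name = f"projects/{project_id}/logs/{LOG_IDS[log_type]}"
    # Assumption: entries set protoPayload.serviceName to the service name.
    return f'logName="{log_name}" AND protoPayload.serviceName="{SERVICE}"'


project = "MY_PROJECT_ID"
command = [
    "gcloud", "logging", "read", audit_log_filter(project, "data_access"),
    f"--project={project}", "--limit=20",
]
# Print a shell-quoted command that you can paste into a terminal.
print(shlex.join(command))
```

Reading Data Access logs needs more access than reading Admin Activity logs, for example the Private Logs Viewer role (`roles/logging.privateLogViewer`).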

#### Request IDs

Successful responses from Claude Models on Google Cloud (Anthropic managed) carry the [`request-id`](https://platform.claude.com/docs/en/api/errors#request-id) header.
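
Logging this value lets you refer to a specific request later. The following is a minimal sketch that uses only the standard library. It assumes the `ANTHROPIC_GOOGLE_CLOUD_PROJECT` and `ANTHROPIC_GOOGLE_CLOUD_WORKSPACE_ID` environment variables are set and that you use the `global` location. The `send_message` function is hypothetical.

```python
import json
import os
import urllib.request
from typing import Optional, Tuple


def send_message(access_token: str, prompt: str) -> Tuple[dict, Optional[str]]:
    """Hypothetical helper: send one message and return (body, request ID)."""
    # Assumption: both variables are set and the location is global.
    project = os.environ["ANTHROPIC_GOOGLE_CLOUD_PROJECT"]
    workspace = os.environ["ANTHROPIC_GOOGLE_CLOUD_WORKSPACE_ID"]
    url = (
        f"https://claude.googleapis.com/v1/projects/{project}"
        f"/locations/global/workspaces/{workspace}/invoke/v1/messages"
    )
    payload = {
        "model": "claude-opus-5-6",
        "max_tokens": 1024,
        "messages": [{"role": "user", "content": prompt}],
    }
    request = urllib.request.Request(
        url,
        data=json.dumps(payload).encode(),
        headers={
            "Authorization": f"Bearer {access_token}",
            "content-type": "application/json",
            "anthropic-version": "2026-10-21",
        },
        method="POST",
    )
    # urlopen raises HTTPError on an error status, so this runs only on success.
    with urllib.request.urlopen(request) as response:
        body = json.loads(response.read())
        # get() returns None if the header is missing.
        return body, response.headers.get("request-id")
```

Pass it a token from `gcloud auth application-default print-access-token`, then write the returned ID to your application logs.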

## Moving from an existing Anthropic organization

You can’t convert an existing Anthropic organization, including one you use with the Claude API directly, into an organization for Claude Models on Google Cloud (Anthropic managed).

Plan the move as a cutover to a new organization:

* **Create the new organization first.** Follow [Set up your account](https://platform.claude.com/docs/en/build-with-claude/claude-models-on-google-cloud/anthropic-managed#set-up-your-account).
* **Recreate access and configuration.** API keys, workspaces, and Claude Console settings don’t carry over. Grant [IAM roles](https://platform.claude.com/docs/en/build-with-claude/claude-models-on-google-cloud/anthropic-managed#iam-roles) on the project instead of creating API keys. To recreate your workspaces, see [Workspaces](https://platform.claude.com/docs/en/build-with-claude/claude-models-on-google-cloud/anthropic-managed#workspaces). For ZDR arrangements, see [Data retention](https://platform.claude.com/docs/en/build-with-claude/claude-models-on-google-cloud/anthropic-managed#data-retention).
* **Plan for stored resources.** Files, skills, batches, and Claude Managed Agents resources stay in the existing organization.
* **Update your integration.** For what changes and what stays the same, see [Making requests](https://platform.claude.com/docs/en/build-with-claude/claude-models-on-google-cloud/anthropic-managed#making-requests). To check the features that your code uses, see the [Feature support](https://platform.claude.com/docs/en/build-with-claude/claude-models-on-google-cloud/anthropic-managed#feature-support) section.
* **Cut over on your own schedule.** The two organizations are independent and can serve traffic in parallel, so you can move workloads gradually. The existing organization keeps its current billing. Before you shift production traffic, check the [rate limits for Claude Models on Google Cloud (Anthropic managed)](https://platform.claude.com/docs/en/build-with-claude/claude-models-on-google-cloud/anthropic-managed#rate-limits).
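
One way to move traffic gradually is hash-based routing: each workload gets a stable bucket, and you raise a percentage over time. The following sketch shows that approach under the assumption that each workload has a stable key, such as a customer or job name. All names and keys are hypothetical.

```python
import hashlib

# Hypothetical workloads that still depend on files, skills, batches, or
# Claude Managed Agents resources stored in the existing organization.
PINNED_TO_EXISTING = {"nightly-batch-report"}


def use_new_organization(workload_key: str, percent: int) -> bool:
    """Hypothetical helper: decide which organization serves a workload."""
    if workload_key in PINNED_TO_EXISTING:
        return False
    # SHA-256 gives the same bucket (0 to 99) in every process and on every run.
    digest = hashlib.sha256(workload_key.encode()).digest()
    bucket = int.from_bytes(digest[:8], "big") % 100
    return bucket < percent


for key in ("customer-a", "customer-b", "nightly-batch-report"):
    target = "new" if use_new_organization(key, percent=25) else "existing"
    print(f"{key}: {target} organization")
```

A workload that moves at 25% stays on the new organization as you raise the percentage, so it doesn’t switch back and forth. Remove a key from the pinned set after you recreate its resources in the new organization.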

## Migrating from Claude Models on Google Cloud (Google managed)

To move to Claude Models on Google Cloud (Anthropic managed), complete the following steps. Before you move workloads that rely on a ZDR arrangement, see [Data retention](https://platform.claude.com/docs/en/build-with-claude/claude-models-on-google-cloud/anthropic-managed#data-retention). For what changes when you move, see [How the two Google Cloud offerings differ](https://platform.claude.com/docs/en/build-with-claude/claude-models-on-google-cloud/overview#how-the-two-google-cloud-offerings-differ).

<Steps>
  <Step title="Set up your account">
    Complete every step in [Set up your account](https://platform.claude.com/docs/en/build-with-claude/claude-models-on-google-cloud/anthropic-managed#set-up-your-account).
  </Step>

  <Step title="Set up access">
    Grant `roles/claude.user` to each identity that calls Claude Models on Google Cloud (Anthropic managed). Set your project and workspace ID as environment variables. For both, see [Before making API calls](https://platform.claude.com/docs/en/build-with-claude/claude-models-on-google-cloud/anthropic-managed#before-making-api-calls).
  </Step>

  <Step title="Install the SDK package">
    Install the package that provides the client for Claude Models on Google Cloud (Anthropic managed). See [Install an SDK](https://platform.claude.com/docs/en/build-with-claude/claude-models-on-google-cloud/anthropic-managed#install-an-sdk).
  </Step>

  <Step title="Replace the import and the client">
    Change the code that imports and creates your client. Replace the Google managed name with the Anthropic managed name for your language:

    | Language           | Google managed            | Anthropic managed              |
    | ------------------ | ------------------------- | ------------------------------ |
    | Python, TypeScript | `AnthropicVertex`         | `AnthropicGoogleCloud`         |
    | C#                 | `AnthropicVertexClient`   | `AnthropicGoogleCloudClient`   |
    | Go                 | `vertex.WithGoogleAuth()` | `googlecloud.NewClient()`      |
    | Java               | `VertexBackend`           | `GoogleCloudBackend`           |
    | PHP                | `Anthropic\Vertex\Client` | `Anthropic\GoogleCloud\Client` |
    | Ruby               | `Anthropic::VertexClient` | `Anthropic::GoogleCloudClient` |
    | Rust               | `vertex::ClientBuilder`   | `google_cloud::Client`         |

    In a cURL request, change the URL, the headers, and the body. The model ID moves from the URL to the body, and the API version moves from the body to the `anthropic-version` header.

    Your current code creates a client for Claude Models on Google Cloud (Google managed). For example, the following code creates that client with the global endpoint:

    <CodeGroup exclude="shell:CLI">
      ```bash cURL
      curl https://aiplatform.googleapis.com/v1/projects/MY_PROJECT_ID/locations/global/publishers/anthropic/models/claude-opus-5-6:rawPredict \
        -H "Authorization: Bearer $(gcloud auth print-access-token)" \
        -H "Content-Type: application/json" \
        -d '{
          "anthropic_version": "2026-10-21",
          "messages": [{"role": "user", "content": "Hey Claude!"}],
          "max_tokens": 1024
        }'
      ```

      <CodeGroupItem language="CLI">
        The `ant` CLI doesn’t support Claude Models on Google Cloud (Google managed).
      </CodeGroupItem>

      ```python Python
      from anthropic import AnthropicVertex

      project_id = "MY_PROJECT_ID"
      region = "global"

      client = AnthropicVertex(project_id=project_id, region=region)
      ```

      ```typescript TypeScript
      import { AnthropicVertex } from "@anthropic-ai/vertex-sdk";

      const projectId = "MY_PROJECT_ID";
      const region = "global";

      const client = new AnthropicVertex({
        projectId,
        region
      });
      ```

      ```csharp C#
      using Anthropic.Vertex;

      var projectId = "MY_PROJECT_ID";
      var region = "global";

      var client = new AnthropicVertexClient(new AnthropicVertexCredentials(region, projectId));
      ```

      ```go Go
      package main

      import (
      	"context"

      	"github.com/anthropics/anthropic-sdk-go/v2"
      	"github.com/anthropics/anthropic-sdk-go/v2/vertex"
      )

      func main() {
      	// Uses default Google Cloud credentials
      	client := anthropic.NewClient(
      		vertex.WithGoogleAuth(context.Background(), "global", "MY_PROJECT_ID"),
      	)
      	_ = client // Replace with your Messages API calls
      }
      ```

      ```java Java
      import com.anthropic.client.AnthropicClient;
      import com.anthropic.client.okhttp.AnthropicOkHttpClient;
      import com.anthropic.vertex.backends.VertexBackend;
      import com.google.auth.oauth2.GoogleCredentials;

      void main() throws Exception {
          AnthropicClient client = AnthropicOkHttpClient.builder()
              .backend(
                  VertexBackend.builder()
                      .googleCredentials(GoogleCredentials.getApplicationDefault())
                      .region("global")
                      .project("MY_PROJECT_ID")
                      .build()
              )
              .build();
      }
      ```

      ```php PHP
      use Anthropic\Vertex;

      $client = Vertex\Client::fromEnvironment(
          region: 'global',
          projectId: 'MY_PROJECT_ID',
      );
      ```

      ```ruby Ruby
      require "anthropic"

      client = Anthropic::VertexClient.new(
        region: "global",
        project_id: "MY_PROJECT_ID"
      )
      ```

      ```rust Rust
      use anthropic::platforms::vertex;

      fn main() -> Result<(), Box<dyn std::error::Error>> {
          let client = vertex::ClientBuilder::from_env()
              .region("global")
              .project("MY_PROJECT_ID")
              .build()?;
          Ok(())
      }
      ```
    </CodeGroup>

    The following code creates the client for Claude Models on Google Cloud (Anthropic managed). The cURL and CLI examples have no client to create, so they send a message instead:

    <CodeGroup>
      ```bash cURL
      curl "https://claude.googleapis.com/v1/projects/$ANTHROPIC_GOOGLE_CLOUD_PROJECT/locations/global/workspaces/$ANTHROPIC_GOOGLE_CLOUD_WORKSPACE_ID/invoke/v1/messages" \
        -H "Authorization: Bearer $(gcloud auth application-default print-access-token)" \
        -H "content-type: application/json" \
        -H "anthropic-version: 2026-10-21" \
        -d '{
          "model": "claude-opus-5-6",
          "max_tokens": 1024,
          "messages": [
            {"role": "user", "content": "Hello, Claude"}
          ]
        }'
      ```

      ```bash CLI
      ant messages create \
        --model claude-opus-5-6 \
        --max-tokens 1024 \
        --message '{role: user, content: "Hello, Claude"}'
      ```

      ```python Python
      from anthropic import AnthropicGoogleCloud

      client = AnthropicGoogleCloud()
      ```

      ```typescript TypeScript
      import { AnthropicGoogleCloud } from "@anthropic-ai/google-cloud-sdk";

      const client = new AnthropicGoogleCloud();
      ```

      ```csharp C#
      using Anthropic.GoogleCloud;

      var client = new AnthropicGoogleCloudClient();
      ```

      ```go Go
      package main

      import (
      	"context"

      	"github.com/anthropics/anthropic-sdk-go/v2/googlecloud"
      )

      func main() {
      	// Reads the project and workspace ID from environment variables
      	client, err := googlecloud.NewClient(context.Background(), googlecloud.ClientConfig{})
      	if err != nil {
      		panic(err)
      	}
      	_ = client // Replace with your Messages API calls
      }
      ```

      ```java Java
      import com.anthropic.client.AnthropicClient;
      import com.anthropic.client.okhttp.AnthropicOkHttpClient;
      import com.anthropic.googlecloud.backends.GoogleCloudBackend;

      void main() {
          AnthropicClient client = AnthropicOkHttpClient.builder()
              .backend(GoogleCloudBackend.fromEnv())
              .build();
      }
      ```

      ```php PHP
      use Anthropic\GoogleCloud\Client;

      $client = new Client();
      ```

      ```ruby Ruby
      require "anthropic"

      client = Anthropic::GoogleCloudClient.new
      ```

      ```rust Rust
      use anthropic::platforms::google_cloud;

      fn main() -> Result<(), Box<dyn std::error::Error>> {
          let client = google_cloud::Client::from_env()?;
          Ok(())
      }
      ```
    </CodeGroup>

    The new client reads your project and workspace ID from the environment variables you set in [Find your workspace ID](https://platform.claude.com/docs/en/build-with-claude/claude-models-on-google-cloud/anthropic-managed#find-your-workspace-id). You don’t pass them when you create the client. Your Messages API calls stay as they are, except for the model IDs and features in the next step.
  </Step>

  <Step title="Check model IDs and features">
    * **Model IDs:** If you use a model earlier than Claude 4.6, replace the `@` before the snapshot date in its ID with a hyphen. For example, `claude-haiku-4-5@20251001` becomes `claude-haiku-4-5-20251001`. For the models and their IDs, see [API model IDs](https://platform.claude.com/docs/en/build-with-claude/claude-models-on-google-cloud/anthropic-managed#api-model-ids).
    * **Features:** Check [Feature support](https://platform.claude.com/docs/en/build-with-claude/claude-models-on-google-cloud/anthropic-managed#feature-support) for each feature your code uses.
    * **Location:** If you use a multi-region or regional endpoint today, check which location Claude Models on Google Cloud (Anthropic managed) uses. See [Project, location, and workspace resolution](https://platform.claude.com/docs/en/build-with-claude/claude-models-on-google-cloud/anthropic-managed#project-location-and-workspace-resolution).
  </Step>

  <Step title="Run a test request">
    Run the request in [Making requests](https://platform.claude.com/docs/en/build-with-claude/claude-models-on-google-cloud/anthropic-managed#making-requests) to check that your setup works. Then run your own code. If a call fails with a permission error, see [Troubleshooting account setup](https://platform.claude.com/docs/en/build-with-claude/claude-models-on-google-cloud/anthropic-managed#troubleshooting-account-setup). Before you move production traffic, check the [rate limits for Claude Models on Google Cloud (Anthropic managed)](https://platform.claude.com/docs/en/build-with-claude/claude-models-on-google-cloud/anthropic-managed#rate-limits).
  </Step>
</Steps>
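
If you call the API over HTTP without an SDK, the request and model ID changes in these steps can be sketched as one conversion. This minimal sketch follows the two cURL examples. It assumes a `rawPredict` URL and the `global` location, and it doesn’t check feature support. The function names are hypothetical.

```python
import re
from typing import Tuple


def convert_model_id(model_id: str) -> str:
    """Hypothetical helper: replace the @ before a snapshot date with a hyphen."""
    return model_id.replace("@", "-")


def convert_request(
    old_url: str, old_body: dict, project: str, workspace_id: str
) -> Tuple[str, dict, dict]:
    """Hypothetical helper: return the new URL, headers, and body."""
    # Assumption: the old URL ends in /models/<model ID>:rawPredict.
    match = re.search(r"/models/([^/:]+):rawPredict$", old_url)
    if match is None:
        raise ValueError("Expected a rawPredict URL")

    # Assumption: the global location.
    url = (
        f"https://claude.googleapis.com/v1/projects/{project}"
        f"/locations/global/workspaces/{workspace_id}/invoke/v1/messages"
    )
    # The API version is now a header. Add the Authorization header when you send.
    headers = {"content-type": "application/json", "anthropic-version": "2026-10-21"}
    # Drop the version field from the body and add the model ID from the old URL.
    body = {k: v for k, v in old_body.items() if k != "anthropic_version"}
    body["model"] = convert_model_id(match.group(1))
    return url, headers, body


new_url, new_headers, new_body = convert_request(
    "https://aiplatform.googleapis.com/v1/projects/MY_PROJECT_ID/locations/global"
    "/publishers/anthropic/models/claude-haiku-4-5@20251001:rawPredict",
    {
        "anthropic_version": "2026-10-21",
        "messages": [{"role": "user", "content": "Hey Claude!"}],
        "max_tokens": 1024,
    },
    project="MY_PROJECT_ID",
    workspace_id="MY_WORKSPACE_ID",  # Placeholder
)
print(new_body["model"])  # claude-haiku-4-5-20251001
```

An ID with no `@`, such as `claude-opus-5-6`, passes through unchanged.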

## Support

[Google Cloud Support](https://cloud.google.com/support) handles your Google Cloud account, access, and billing. [Anthropic Support](https://support.claude.com/en/articles/9015913-how-to-get-support) handles Claude itself, including models, API errors, and rate limits. To request higher limits, see the [rate limits for Claude Models on Google Cloud (Anthropic managed)](https://platform.claude.com/docs/en/build-with-claude/claude-models-on-google-cloud/anthropic-managed#rate-limits).

## Next steps

<CardGroup cols={2}>
  <Card title="Features overview" icon="stack" href="https://platform.claude.com/docs/en/build-with-claude/overview">
    Explore Claude’s features.
  </Card>

  <Card title="IAM permissions" icon="lock" href="https://platform.claude.com/docs/en/api/claude-models-on-google-cloud-anthropic-managed-iam-permissions">
    Look up permissions, roles, and audit log types.
  </Card>

  <Card title="Model deprecations" icon="arrow-clockwise" href="https://platform.claude.com/docs/en/about-claude/model-deprecations">
    As safer and more capable models launch, Anthropic regularly retires older ones. See all API deprecations, along with recommended replacements.
  </Card>

  <Card title="Google Cloud Marketplace" icon="coins" href="https://console.cloud.google.com/marketplace">
    Manage your subscription and billing.
  </Card>
</CardGroup>