---
title: Claude Models on Google Cloud (Google managed)
url: https://platform.claude.com/docs/en/build-with-claude/claude-models-on-google-cloud/google-managed
description: Set up Claude Models on Google Cloud (Google managed), which Google operates as part of Google Cloud's Agent Platform. Then, call Claude with the Anthropic SDK or cURL.
---

[Claude Models on Google Cloud](https://platform.claude.com/docs/en/build-with-claude/claude-models-on-google-cloud/overview) compares the two Google Cloud offerings. It also shows how to tell which one you use.

## Before making API calls

To use Claude Models on Google Cloud (Google managed), you need:

1. A Google Cloud project that can use Agent Platform. For setup steps, see Google Cloud’s [Anthropic Claude models on Agent Platform](https://docs.cloud.google.com/gemini-enterprise-agent-platform/models/partner-models/claude) page.

2. The [gcloud CLI](https://cloud.google.com/sdk/docs/install) installed, for local development.

3. For the identity making the calls, an IAM role that includes the `aiplatform.endpoints.predict` permission, such as Agent Platform User (`roles/aiplatform.user`). For details, see [Enable partner models](https://docs.cloud.google.com/gemini/platform/models/partner-models/enable-partner-models) in Google Cloud’s documentation.

4. Google Cloud credentials for that identity:

   * **SDK:** The client uses Application Default Credentials. To set them up, you might need to run `gcloud auth application-default login`.
   * **cURL:** You can get a token from `gcloud auth print-access-token`. That command uses the gcloud CLI’s own login, so run `gcloud auth login` or `gcloud init` first.

5. For any example that calls Claude Opus 5.6, a project with [data sharing turned on](https://platform.claude.com/docs/en/build-with-claude/claude-models-on-google-cloud/google-managed#data-sharing) or zero data retention approved for that model. Otherwise, requests return a 403 error.
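
If you send raw HTTP requests from code instead of cURL, you can get the token the same way. The following is a minimal sketch, assuming the gcloud CLI is on your `PATH` and logged in. The names `gcloud_access_token` and `request_headers` are hypothetical helpers and aren’t part of any SDK.

```python
import shutil
import subprocess


def gcloud_access_token() -> str:
    """Hypothetical helper: return a token for the gcloud CLI's own login."""
    # Assumption: the gcloud CLI is on PATH and `gcloud auth login` has been run.
    gcloud = shutil.which("gcloud")
    if gcloud is None:
        raise RuntimeError("Install the gcloud CLI, then run `gcloud auth login`.")
    result = subprocess.run(
        [gcloud, "auth", "print-access-token"],
        check=True,
        capture_output=True,
        text=True,
    )
    # The command prints the token followed by a newline.
    return result.stdout.strip()


def request_headers(token: str) -> dict:
    """Hypothetical helper: build the two headers that the cURL examples send."""
    return {
        "Authorization": f"Bearer {token}",
        "Content-Type": "application/json",
    }
```

Call `request_headers(gcloud_access_token())` before you send a request. Access tokens are short-lived, so a long-running process needs to fetch a new one periodically.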

### Install an SDK

The [client SDK](https://platform.claude.com/docs/en/cli-sdks-libraries/overview) supports Claude Models on Google Cloud (Google managed) through `AnthropicVertex` (C#: `AnthropicVertexClient`; Go: `vertex.WithGoogleAuth()`; Java: `VertexBackend`; PHP: `Anthropic\Vertex\Client`; Ruby: `Anthropic::VertexClient`; Rust: `vertex::Client`). Install the package that provides it:

<Tabs>
  <Tab title="Python">
    ```bash
    pip install -U "anthropic[vertex]"
    ```
  </Tab>

  <Tab title="TypeScript">
    ```bash
    npm install @anthropic-ai/vertex-sdk
    ```
  </Tab>

  <Tab title="C#">
    ```bash
    dotnet add package Anthropic.Vertex
    ```
  </Tab>

  <Tab title="Go">
    ```bash
    go get github.com/anthropics/anthropic-sdk-go/v2
    go get github.com/anthropics/anthropic-sdk-go/v2/vertex
    ```
  </Tab>

  <Tab title="Java">
    <Tabs>
      <Tab title="Gradle">
        ```kotlin
        implementation("com.anthropic:anthropic-java:3.27.0")
        implementation("com.anthropic:anthropic-java-vertex:3.27.0")
        ```
      </Tab>

      <Tab title="Maven">
        ```xml
        <dependency>
            <groupId>com.anthropic</groupId>
            <artifactId>anthropic-java</artifactId>
            <version>3.27.0</version>
        </dependency>
        <dependency>
            <groupId>com.anthropic</groupId>
            <artifactId>anthropic-java-vertex</artifactId>
            <version>3.27.0</version>
        </dependency>
        ```
      </Tab>
    </Tabs>
  </Tab>

  <Tab title="PHP">
    ```bash
    composer require anthropic-ai/sdk google/auth
    ```
  </Tab>

  <Tab title="Ruby">
    ```bash
    bundle add anthropic
    bundle add googleauth
    ```
  </Tab>

  <Tab title="Rust">
    ```bash
    cargo add anthropic --features vertex
    cargo add tokio --features macros,rt-multi-thread
    ```
  </Tab>
</Tabs>

The `ant` CLI doesn’t support Claude Models on Google Cloud (Google managed). Use cURL or an SDK instead.

## Making requests

Requests to Claude Models on Google Cloud (Google managed) go to an Agent Platform endpoint URL that ends in `:rawPredict`. Streaming requests use `:streamRawPredict` instead.

A request is nearly identical to a [Messages API](https://platform.claude.com/docs/en/api/messages/create) request. It differs in two main ways:

* **Model:** The endpoint URL names the model. In a cURL request, leave `model` out of the body.
* **Version:** In a cURL request, pass `anthropic_version` in the body and not as a header. Set it to `vertex-2023-10-16` or to [API version `2026-10-21`](https://platform.claude.com/docs/en/api/migration-2026-10-21).

The SDK handles both differences for you. It moves your `model` value into the URL and sets `anthropic_version` to the API version that it uses with the Claude API. For the model IDs to pass, see [API model IDs](https://platform.claude.com/docs/en/build-with-claude/claude-models-on-google-cloud/google-managed#api-model-ids).
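
To show what these differences mean for a raw request, the following sketch turns a Messages API request body into an Agent Platform URL and body for the global endpoint. It isn’t the SDK’s code. The `to_agent_platform` function is a hypothetical helper, and it assumes that a `stream` value of `True` in the body marks a streaming request.

```python
import json


def to_agent_platform(request: dict, project_id: str) -> tuple:
    """Hypothetical helper: return (url, body) for the global endpoint."""
    body = dict(request)  # Copy so that the caller's request is unchanged.

    # Model: move it out of the body and into the URL.
    model = body.pop("model")

    # Version: pass it in the body, not as a header.
    body["anthropic_version"] = "2026-10-21"

    # Assumption: "stream": True in the body marks a streaming request.
    method = "streamRawPredict" if body.get("stream") else "rawPredict"

    url = (
        f"https://aiplatform.googleapis.com/v1/projects/{project_id}"
        f"/locations/global/publishers/anthropic/models/{model}:{method}"
    )
    return url, body


url, body = to_agent_platform(
    {
        "model": "claude-opus-5-6",
        "max_tokens": 1024,
        "messages": [{"role": "user", "content": "Hey Claude!"}],
    },
    project_id="MY_PROJECT_ID",
)
print(url)
print(json.dumps(body, indent=2))
```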

The following examples use the [global endpoint](https://platform.claude.com/docs/en/build-with-claude/claude-models-on-google-cloud/google-managed#global-multi-region-and-regional-endpoints), and the SDK client authenticates with [Application Default Credentials](https://platform.claude.com/docs/en/build-with-claude/claude-models-on-google-cloud/google-managed#before-making-api-calls):

<CodeGroup exclude="shell:CLI">
  ```bash cURL
  curl https://aiplatform.googleapis.com/v1/projects/MY_PROJECT_ID/locations/global/publishers/anthropic/models/claude-opus-5-6:rawPredict \
    -H "Authorization: Bearer $(gcloud auth print-access-token)" \
    -H "Content-Type: application/json" \
    -d '{
      "anthropic_version": "2026-10-21",
      "messages": [{"role": "user", "content": "Hey Claude!"}],
      "max_tokens": 1024
    }'
  ```

  <CodeGroupItem language="CLI">
    The `ant` CLI doesn’t support Claude Models on Google Cloud (Google managed).
  </CodeGroupItem>

  ```python Python
  from anthropic import AnthropicVertex

  project_id = "MY_PROJECT_ID"
  region = "global"

  client = AnthropicVertex(project_id=project_id, region=region)

  message = client.messages.create(
      model="claude-opus-5-6",
      max_tokens=1024,
      messages=[
          {
              "role": "user",
              "content": "Hey Claude!",
          }
      ],
  )
  print(message)
  ```

  ```typescript TypeScript
  import { AnthropicVertex } from "@anthropic-ai/vertex-sdk";

  const projectId = "MY_PROJECT_ID";
  const region = "global";

  // Goes through the standard `google-auth-library` flow.
  const client = new AnthropicVertex({
    projectId,
    region
  });

  const result = await client.messages.create({
    model: "claude-opus-5-6",
    max_tokens: 1024,
    messages: [
      {
        role: "user",
        content: "Hey Claude!"
      }
    ]
  });
  console.log(JSON.stringify(result, null, 2));
  ```

  ```csharp C#
  using Anthropic.Models.Messages;
  using Anthropic.Vertex;

  var projectId = "MY_PROJECT_ID";
  var region = "global";

  var client = new AnthropicVertexClient(new AnthropicVertexCredentials(region, projectId));

  var parameters = new MessageCreateParams
  {
      Model = Model.ClaudeOpus5_6,
      MaxTokens = 1024,
      Messages = [new UserMessageParam { Content = "Hey Claude!" }]
  };

  var message = await client.Messages.Create(parameters);
  Console.WriteLine(message);
  ```

  ```go Go
  package main

  import (
  	"context"
  	"fmt"

  	"github.com/anthropics/anthropic-sdk-go/v2"
  	"github.com/anthropics/anthropic-sdk-go/v2/vertex"
  )

  func main() {
  	// Uses Application Default Credentials. Arguments: context, region, project ID.
  	client := anthropic.NewClient(
  		vertex.WithGoogleAuth(context.Background(), "global", "MY_PROJECT_ID"),
  	)

  	message, err := client.Messages.New(context.Background(), anthropic.MessageNewParams{
  		Model:     anthropic.ModelClaudeOpus5_6,
  		MaxTokens: 1024,
  		Messages: []anthropic.MessageParam{
  			anthropic.NewUserMessage(anthropic.NewTextBlock("Hey Claude!")),
  		},
  	})
  	if err != nil {
  		panic(err)
  	}
  	fmt.Printf("%+v\n", message)
  }
  ```

  ```java Java
  import com.anthropic.client.AnthropicClient;
  import com.anthropic.client.okhttp.AnthropicOkHttpClient;
  import com.anthropic.models.messages.Message;
  import com.anthropic.models.messages.MessageCreateParams;
  import com.anthropic.models.messages.Model;
  import com.anthropic.vertex.backends.VertexBackend;
  import com.google.auth.oauth2.GoogleCredentials;

  void main() throws Exception {
      AnthropicClient client = AnthropicOkHttpClient.builder()
          .backend(
              VertexBackend.builder()
                  .googleCredentials(GoogleCredentials.getApplicationDefault())
                  .region("global")
                  .project("MY_PROJECT_ID")
                  .build()
          )
          .build();

      Message message = client
          .messages()
          .create(
              MessageCreateParams.builder()
                  .model(Model.CLAUDE_OPUS_5_6)
                  .maxTokens(1024)
                  .addUserMessage("Hey Claude!")
                  .build()
          );

      IO.println(message);
  }
  ```

  ```php PHP
  <?php

  require __DIR__ . '/vendor/autoload.php';

  use Anthropic\Messages\Model;
  use Anthropic\Messages\TextBlock;
  use Anthropic\Vertex\Client;

  $client = Client::fromEnvironment(
      region: 'global',
      projectId: 'MY_PROJECT_ID',
  );

  $message = $client->messages->create(
      maxTokens: 1024,
      messages: [
          ['role' => 'user', 'content' => 'Hey Claude!']
      ],
      model: Model::CLAUDE_OPUS_5_6,
  );

  foreach ($message->content as $block) {
      if ($block instanceof TextBlock) {
          echo $block->text . PHP_EOL;
      }
  }
  ```

  ```ruby Ruby
  require "anthropic"

  client = Anthropic::VertexClient.new(
    region: "global",
    project_id: "MY_PROJECT_ID"
  )

  message = client.messages.create(
    model: Anthropic::Model::CLAUDE_OPUS_5_6,
    max_tokens: 1024,
    messages: [{ role: "user", content: "Hey Claude!" }]
  )

  message.content.grep(Anthropic::Models::TextBlock).each { |block| puts block.text }
  ```

  ```rust Rust
  use anthropic::{
      platforms::vertex,
      types::messages::{MessageCreateParams, MessageParam, Model},
  };

  #[tokio::main]
  async fn main() -> Result<(), Box<dyn std::error::Error>> {
      let client = vertex::ClientBuilder::from_env()
          .region("global")
          .project("MY_PROJECT_ID")
          .build()?;

      let question = MessageParam::user("Hey Claude!");
      let params = MessageCreateParams::builder()
          .model(Model::ClaudeOpus5_6)
          .max_tokens(1024)
          .messages([question])
          .build();
      let message = client.messages().create(params).await?;
      println!("{message:#?}");
      Ok(())
  }
  ```
</CodeGroup>
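
These examples wait for the full response. The following is a minimal streaming sketch, assuming that the Python `AnthropicVertex` client offers the same `messages.stream()` helper as the Claude API client. The `stream_reply` function is a hypothetical name.

```python
def stream_reply(client, prompt: str) -> str:
    """Hypothetical helper: print text as it arrives and return the full reply."""
    parts = []
    # Assumption: `client` is an AnthropicVertex client with messages.stream().
    with client.messages.stream(
        model="claude-opus-5-6",
        max_tokens=1024,
        messages=[{"role": "user", "content": prompt}],
    ) as stream:
        # text_stream yields only the text deltas of the response.
        for text in stream.text_stream:
            print(text, end="", flush=True)
            parts.append(text)
    print()
    return "".join(parts)
```

Pass it the client from the Python example, as in `stream_reply(client, "Hey Claude!")`.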

### API model IDs

| Model | Agent Platform API model ID |
| :---- | :---- |
| Claude Fable 5.2 | `claude-fable-5-2` |
| Claude Mythos 5.2 ([limited availability](https://support.claude.com/articles/14604842)) | `claude-mythos-5-2` |
| Claude Fable 5.1 | `claude-fable-5-1` |
| Claude Mythos 5.1 ([limited availability](https://support.claude.com/articles/14604842)) | `claude-mythos-5-1` |
| Claude Fable 5 | `claude-fable-5` |
| Claude Mythos 5 ([limited availability](https://support.claude.com/articles/14604842)) | `claude-mythos-5` |
| Claude Opus 5.6 | `claude-opus-5-6` |
| Claude Opus 5.5 | `claude-opus-5-5` |
| Claude Opus 5 | `claude-opus-5` |
| Claude Opus 4.8 | `claude-opus-4-8` |
| Claude Opus 4.7 | `claude-opus-4-7` |
| Claude Opus 4.6 | `claude-opus-4-6` |
| Claude Opus 4.5 ([deprecated](https://platform.claude.com/docs/en/about-claude/model-deprecations)) | `claude-opus-4-5@20251101` |
| Claude Opus 4.1 ([deprecated](https://platform.claude.com/docs/en/about-claude/model-deprecations)) | `claude-opus-4-1@20250805` |
| Claude Opus 4 ([deprecated](https://platform.claude.com/docs/en/about-claude/model-deprecations)) | `claude-opus-4@20250514` |
| Claude Sonnet 5.6 | `claude-sonnet-5-6` |
| Claude Sonnet 5.5 | `claude-sonnet-5-5` |
| Claude Sonnet 5 | `claude-sonnet-5` |
| Claude Sonnet 4.6 | `claude-sonnet-4-6` |
| Claude Sonnet 4 ([deprecated](https://platform.claude.com/docs/en/about-claude/model-deprecations)) | `claude-sonnet-4@20250514` |
| Claude Haiku 5.5 | `claude-haiku-5-5` |
| Claude Haiku 4.5 | `claude-haiku-4-5@20251001` |

Claude Models on Google Cloud (Google managed) offers different Claude models in different regions. To check which models a region offers, search “Claude” in [Model Garden](https://cloud.google.com/model-garden) or see Google Cloud’s [Anthropic Claude models on Agent Platform](https://docs.cloud.google.com/gemini-enterprise-agent-platform/models/partner-models/claude) page.

Google sets the lifecycle dates for the models that Claude Models on Google Cloud (Google managed) serves. These dates can differ from the Claude API schedule. For a model’s current retirement date, see Google Cloud’s [Anthropic Claude models on Agent Platform](https://docs.cloud.google.com/gemini-enterprise-agent-platform/models/partner-models/claude) page. For what Deprecated and Retired mean, see [Model deprecations](https://platform.claude.com/docs/en/about-claude/model-deprecations).

<Note>
  Claude Mythos Preview is a research preview. Claude Models on Google Cloud (Google managed) offers it to invited customers. For more information, see [Project Glasswing](https://anthropic.com/glasswing).
</Note>

To let Claude Code migrate your code to a newer model, run this command in Claude Code:

```text
/claude-api migrate this project to the latest Claude Opus model
```

## Global, multi-region, and regional endpoints

Claude Models on Google Cloud (Google managed) offers three endpoint types. You choose one with the region value you pass when you create the client. In a cURL request, the endpoint type sets the host and the `locations` segment of the URL.

| Endpoint type | Region value | Host |
| ----- | ----- | ----- |
| **Global** (recommended) | `"global"` | `aiplatform.googleapis.com` |
| **Multi-region** | `"us"` or `"eu"` | `aiplatform.us.rep.googleapis.com`<br />`aiplatform.eu.rep.googleapis.com` |
| **Regional** | A region, such as `"us-east5"` | `{region}-aiplatform.googleapis.com` |
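
For raw HTTP requests, you build the host and path yourself. The following sketch applies the table’s rules, using the URL path from the cURL examples. The names `endpoint_host` and `raw_predict_url` are hypothetical, and the sketch assumes that any value other than `"global"`, `"us"`, or `"eu"` is a valid region.

```python
def endpoint_host(region: str) -> str:
    """Hypothetical helper: map a region value to its Agent Platform host."""
    if region == "global":
        return "aiplatform.googleapis.com"
    if region in ("us", "eu"):
        return f"aiplatform.{region}.rep.googleapis.com"
    # Assumption: any other value names a single region, such as "us-east5".
    return f"{region}-aiplatform.googleapis.com"


def raw_predict_url(project_id: str, region: str, model: str) -> str:
    """Hypothetical helper: the region value also fills the `locations` segment."""
    return (
        f"https://{endpoint_host(region)}/v1/projects/{project_id}"
        f"/locations/{region}/publishers/anthropic/models/{model}:rawPredict"
    )


for region in ("global", "eu", "us-east5"):
    print(raw_predict_url("MY_PROJECT_ID", region, "claude-sonnet-4-6"))
```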

The endpoint types differ in where they send requests:

* **Global:** Requests go to any region with available capacity. Use it when you want maximum availability and your data residency requirements are flexible.
* **Multi-region:** Requests go to any region in the United States (`"us"`) or the European Union (`"eu"`). Use it when you need data residency within a broad geography and higher availability than a single region.
* **Regional:** Requests go only to the region you name, such as `"us-east5"` or `"europe-west1"`. Use it when you need single-region data residency or must meet strict compliance mandates.

Regional endpoints serve Claude Sonnet 4.6 and earlier models only. For newer models, use a global or multi-region endpoint.

On Claude 4.5 and later models, multi-region and regional endpoints [cost 10 percent more](https://platform.claude.com/docs/en/about-claude/pricing#cloud-platform-pricing) than global endpoints. For regional endpoints, the premium reflects infrastructure costs for dedicated regional capacity.
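
As a rough illustration of the premium, the following sketch estimates what the same usage costs on each endpoint type. It assumes a Claude 4.5 or later model. The `estimated_cost` function and the cost of 100 are hypothetical, not published prices.

```python
from decimal import Decimal

# Multi-region and regional endpoints cost 10 percent more than global.
PREMIUM = Decimal("1.10")


def estimated_cost(global_cost: Decimal, region: str) -> Decimal:
    """Hypothetical helper. Assumes a Claude 4.5 or later model."""
    return global_cost if region == "global" else global_cost * PREMIUM


global_cost = Decimal("100")  # Hypothetical cost on the global endpoint.
print(estimated_cost(global_cost, "global"))  # 100
print(estimated_cost(global_cost, "us"))  # 110.00
```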

All three endpoint types accept pay-as-you-go traffic. To see which ones offer provisioned throughput for a model, open that model’s page from [Anthropic’s Claude on Google Cloud models](https://docs.cloud.google.com/gemini/platform/models/partner-models/claude).

The following examples use the `us` multi-region endpoint. A comment in each example marks the code that sets the region. For a full request on the global endpoint, see [Making requests](https://platform.claude.com/docs/en/build-with-claude/claude-models-on-google-cloud/google-managed#accessing-vertex-ai).

<CodeGroup exclude="shell:CLI">
  ```bash cURL
  # The multi-region identifier, "us" or "eu", appears in the hostname and in the path
  curl https://aiplatform.us.rep.googleapis.com/v1/projects/MY_PROJECT_ID/locations/us/publishers/anthropic/models/claude-opus-5-6:rawPredict \
    -H "Authorization: Bearer $(gcloud auth print-access-token)" \
    -H "Content-Type: application/json" \
    -d '{
      "anthropic_version": "2026-10-21",
      "messages": [{"role": "user", "content": "Hey Claude!"}],
      "max_tokens": 1024
    }'
  ```

  <CodeGroupItem language="CLI">
    The `ant` CLI doesn’t support Claude Models on Google Cloud (Google managed).
  </CodeGroupItem>

  ```python Python
  from anthropic import AnthropicVertex

  project_id = "MY_PROJECT_ID"
  region = "us"  # Multi-region identifier: "us" or "eu"

  client = AnthropicVertex(project_id=project_id, region=region)
  ```

  ```typescript TypeScript
  import { AnthropicVertex } from "@anthropic-ai/vertex-sdk";

  const projectId = "MY_PROJECT_ID";
  const region = "us"; // Multi-region identifier: "us" or "eu"

  const client = new AnthropicVertex({
    projectId,
    region
  });
  ```

  ```csharp C#
  using Anthropic.Vertex;

  var projectId = "MY_PROJECT_ID";
  var region = "us"; // Multi-region identifier: "us" or "eu"

  var client = new AnthropicVertexClient(new AnthropicVertexCredentials(region, projectId));
  ```

  ```go Go
  package main

  import (
  	"context"

  	"github.com/anthropics/anthropic-sdk-go/v2"
  	"github.com/anthropics/anthropic-sdk-go/v2/vertex"
  )

  func main() {
  	// Multi-region identifier: "us" or "eu"
  	client := anthropic.NewClient(
  		vertex.WithGoogleAuth(context.Background(), "us", "MY_PROJECT_ID"),
  	)
  	_ = client // Replace with your Messages API calls.
  }
  ```

  ```java Java
  import com.anthropic.client.AnthropicClient;
  import com.anthropic.client.okhttp.AnthropicOkHttpClient;
  import com.anthropic.vertex.backends.VertexBackend;
  import com.google.auth.oauth2.GoogleCredentials;

  void main() throws Exception {
      // Multi-region identifier: "us" or "eu"
      AnthropicClient client = AnthropicOkHttpClient.builder()
          .backend(
              VertexBackend.builder()
                  .googleCredentials(GoogleCredentials.getApplicationDefault())
                  .region("us")
                  .project("MY_PROJECT_ID")
                  .build()
          )
          .build();
  }
  ```

  ```php PHP
  <?php

  require __DIR__ . '/vendor/autoload.php';

  use Anthropic\Vertex\Client;

  $client = Client::fromEnvironment(
      region: 'us', // Multi-region identifier: "us" or "eu"
      projectId: 'MY_PROJECT_ID',
  );
  ```

  ```ruby Ruby
  require "anthropic"

  client = Anthropic::VertexClient.new(
    region: "us", # Multi-region identifier: "us" or "eu"
    project_id: "MY_PROJECT_ID"
  )
  ```

  ```rust Rust
  use anthropic::platforms::vertex;

  #[tokio::main]
  async fn main() -> Result<(), Box<dyn std::error::Error>> {
      let client = vertex::ClientBuilder::from_env()
          .region("us") // Multi-region identifier: "us" or "eu"
          .project("MY_PROJECT_ID")
          .build()?;
      // ...
      Ok(())
  }
  ```
</CodeGroup>

## Feature support

Features supported on Claude Models on Google Cloud (Google managed) include the following:

* [Messages API](https://platform.claude.com/docs/en/api/messages/create)

* [Prompt caching](https://platform.claude.com/docs/en/build-with-claude/prompt-caching)

* [Thinking](https://platform.claude.com/docs/en/build-with-claude/thinking)

* [Tool use](https://platform.claude.com/docs/en/agents-and-tools/tool-use/overview), including these tools:

  * [Bash tool](https://platform.claude.com/docs/en/agents-and-tools/tool-use/bash-tool)
  * [Browser use tool](https://platform.claude.com/docs/en/agents-and-tools/tool-use/browser-use-tool)
  * [Computer use tool](https://platform.claude.com/docs/en/agents-and-tools/tool-use/computer-use-tool)
  * [Memory tool](https://platform.claude.com/docs/en/agents-and-tools/tool-use/memory-tool)
  * [Text editor tool](https://platform.claude.com/docs/en/agents-and-tools/tool-use/text-editor-tool)
  * [Web search tool](https://platform.claude.com/docs/en/agents-and-tools/tool-use/web-search-tool)

* [Citations](https://platform.claude.com/docs/en/build-with-claude/citations)

* [Structured outputs](https://platform.claude.com/docs/en/build-with-claude/structured-outputs)

* [Resumable Messages](https://platform.claude.com/docs/en/build-with-claude/resumption), in beta

* [Fast mode](https://platform.claude.com/docs/en/build-with-claude/fast-mode) on [supported models](https://platform.claude.com/docs/en/build-with-claude/fast-mode#feature-availability)

[Features overview](https://platform.claude.com/docs/en/build-with-claude/overview) lists every feature. Each feature’s page shows whether Claude Models on Google Cloud (Google managed) supports it.

### Features not supported

Claude Models on Google Cloud (Google managed) doesn’t support the following:

* **Input sources:** The Files API and URL sources for images and documents
* **Server-side tools:** Code execution, web fetch, and advisor
* **Agent infrastructure:** Agent Skills, MCP connector, and programmatic tool calling
* **API endpoints:** Message Batches API, Models API, Admin API, Compliance API, and Usage and Cost API
* **Claude Managed Agents**
* **Server-side fallback:** The [`fallbacks` parameter](https://platform.claude.com/docs/en/build-with-claude/refusals-and-fallback/server-side-fallback)

Instead of server-side fallback, use the [client-side fallback](https://platform.claude.com/docs/en/build-with-claude/refusals-and-fallback/client-side-fallback) pattern.
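
The following is a minimal sketch of one way to fall back on the client, not the pattern from that page. It assumes that a refused request returns a `stop_reason` of `"refusal"`. The `create_with_fallback` function is a hypothetical name.

```python
def create_with_fallback(client, models: list, **params):
    """Hypothetical helper: try each model in order until one doesn't refuse."""
    if not models:
        raise ValueError("Pass at least one model ID.")
    for model in models:
        message = client.messages.create(model=model, **params)
        # Assumption: a refusal is reported as stop_reason == "refusal".
        if message.stop_reason != "refusal":
            return message
    # Every model refused, so return the last response for the caller to handle.
    return message
```

Pass your `AnthropicVertex` client, a list of model IDs in order of preference, and the usual `max_tokens` and `messages` arguments. Each model in the list must be available on the endpoint that the client uses.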

### Context window

On Claude Models on Google Cloud (Google managed), Claude 4.6 and later models and Claude Mythos Preview have a [1M-token context window](https://platform.claude.com/docs/en/build-with-claude/context-windows). Other Claude models have a 200k-token context window.

Agent Platform limits request payloads to 30 MB. When you send large documents or many images, you might reach this limit before the token limit.
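
Because URL sources and the Files API aren’t supported, you typically send images and PDFs inline as base64, which makes them about one third larger. The following sketch checks the size of a request body before you send it. It assumes that 30 MB means 30,000,000 bytes, and the function names are hypothetical.

```python
import base64
import json

# Assumption: 30 MB is read as 30,000,000 bytes, the stricter interpretation.
MAX_PAYLOAD_BYTES = 30_000_000


def image_block(data: bytes, media_type: str) -> dict:
    """Hypothetical helper: wrap raw image bytes in a base64 content block."""
    return {
        "type": "image",
        "source": {
            "type": "base64",
            "media_type": media_type,
            "data": base64.b64encode(data).decode("ascii"),
        },
    }


def payload_size(body: dict) -> int:
    """Hypothetical helper: approximate size of the JSON body in bytes."""
    return len(json.dumps(body).encode("utf-8"))


def fits_payload_limit(body: dict) -> bool:
    """Hypothetical helper: True if the body is within the assumed limit."""
    return payload_size(body) <= MAX_PAYLOAD_BYTES
```

Base64 encodes every 3 bytes as 4 characters, so about 22.5 MB of raw files fills the limit. The SDK’s serialized body might differ slightly in size, so leave some margin.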

## Billing, rate limits, and logging

### Rate limits

Google Cloud manages rate limits and quotas for Claude Models on Google Cloud (Google managed). For details, including how to request a quota increase, see Google Cloud’s [Quotas for Anthropic Claude models](https://docs.cloud.google.com/gemini-enterprise-agent-platform/models/partner-models/claude/quotas) page.

### Billing

Google Cloud invoices you for Claude Models on Google Cloud (Google managed). For prices, see Google Cloud’s [Generative AI pricing](https://cloud.google.com/vertex-ai/generative-ai/pricing#claude-models) page. Prices also depend on the endpoint type. See [Global, multi-region, and regional endpoints](https://platform.claude.com/docs/en/build-with-claude/claude-models-on-google-cloud/google-managed#global-multi-region-and-regional-endpoints).

### Data retention

Google Cloud governs data handling for Claude Models on Google Cloud (Google managed). For details, see [Agent Platform and zero data retention](https://cloud.google.com/vertex-ai/generative-ai/docs/data-governance).

[Covered Models](https://platform.claude.com/docs/en/manage-claude/api-and-data-retention#model-specific-data-retention-requirements), including Claude Opus 5.6, require 30-day data retention unless you qualify to use them with zero data retention. If you need zero data retention, ask your account team whether you qualify.

To meet the retention requirement for Claude Opus 5.6, turn on data sharing. For any other Covered Model, open that model’s page from [Anthropic’s Claude on Google Cloud models](https://docs.cloud.google.com/gemini/platform/models/partner-models/claude) and follow the steps to enable the model.

#### Turn on data sharing for Claude Opus 5.6

Requests to Claude Opus 5.6 return a 403 error until you turn on data sharing. The error message includes `requires data sharing`. Projects approved to use the model with zero data retention are exempt.
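
A 403 error can also have other causes, such as a missing IAM permission. The following sketch separates the two cases by matching the message text. The `explain_403` function and its hint strings are hypothetical.

```python
def explain_403(status_code: int, error_text: str):
    """Hypothetical helper: return a hint for a 403 error, or None otherwise."""
    if status_code != 403:
        return None
    if "requires data sharing" in error_text:
        return "Turn on data sharing for this model and location."
    # Assumption: IAM is the next thing to check for any other 403 error.
    return "Check that the caller has aiplatform.endpoints.predict."
```

With the Python SDK, you might catch `anthropic.PermissionDeniedError` and pass `error.status_code` and `str(error)` to this function.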

<Warning>
  Data sharing gives Anthropic access to the prompts that you send to this model and to the model’s responses. If you need zero data retention, leave data sharing off and contact your Google Cloud or Anthropic account team.
</Warning>

To turn on data sharing:

1. In Model Garden, consent to the Advanced AI Safety Addendum for your project.

2. On the [Claude Opus 5.6 model card](https://console.cloud.google.com/agent-platform/publishers/anthropic/model-garden/claude-opus-5-6), click **Enable**, answer the questions, and accept the terms. If you have a private offer, accept it in Cloud Marketplace instead and enable the model’s location with the `enableModel` API.

3. For each location that you use, such as `global` or `us`, [send a `setPublisherModelConfig` request](https://docs.cloud.google.com/gemini/platform/models/capabilities/request-response-logging#share-requests-responses-with-maas-partners) for `claude-opus-5-6` with these fields:

   * Set `publisherModelConfig.dataSharingEnabledProvider` to `ANTHROPIC`.
   * Set `updateMask` to `dataSharingEnabledProvider`. Without this field, the request replaces your other settings for the model, such as logging.
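
The request in the last step might look like the following sketch, which builds the request without sending it. The `v1beta1` path and the `POST` method are assumptions, so confirm them and the host for your location on the linked Google Cloud page. The `data_sharing_request` function is a hypothetical name.

```python
import json
import urllib.request


def data_sharing_request(
    host: str, project_id: str, location: str, token: str
) -> urllib.request.Request:
    """Hypothetical helper: build, but don't send, the data sharing request."""
    # Assumption: the method is served under v1beta1 at this path.
    url = (
        f"https://{host}/v1beta1/projects/{project_id}/locations/{location}"
        "/publishers/anthropic/models/claude-opus-5-6:setPublisherModelConfig"
    )
    body = {
        "publisherModelConfig": {"dataSharingEnabledProvider": "ANTHROPIC"},
        # Limits the update to this field so that other settings are kept.
        "updateMask": "dataSharingEnabledProvider",
    }
    return urllib.request.Request(
        url,
        data=json.dumps(body).encode("utf-8"),
        headers={
            "Authorization": f"Bearer {token}",
            "Content-Type": "application/json",
        },
        method="POST",  # Assumption: the method takes a POST request.
    )
```

To apply the setting, pass the result to `urllib.request.urlopen()` once for each location that you use.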

VPC Service Controls blocks data sharing by default. If your project is protected by VPC Service Controls, file a support case with Google Cloud to allow data sharing.

### Monitoring and logging

To log prompts and completions for Claude Models on Google Cloud (Google managed), use Agent Platform’s [request-response logging service](https://cloud.google.com/vertex-ai/generative-ai/docs/multimodal/request-response-logging).

Anthropic recommends that you keep at least the last 30 days of logs. The logs help you understand your activity and investigate possible misuse.

<Note>
  Turning on this service doesn’t give Google or Anthropic any access to your content.
</Note>

[Data sharing](https://platform.claude.com/docs/en/build-with-claude/claude-models-on-google-cloud/google-managed#data-sharing) is a separate setting. To keep data sharing on when you change logging, set `updateMask` to `loggingConfig` in your `setPublisherModelConfig` request.
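
The following sketch builds a request body that changes only logging. The fields inside `loggingConfig` (`enabled`, `samplingRate`, and `bigqueryDestination.outputUri`) are assumptions, so confirm them in Google Cloud’s logging documentation. The `logging_config_body` function and the BigQuery table are hypothetical.

```python
import json


def logging_config_body(output_uri: str, sampling_rate: float = 1.0) -> dict:
    """Hypothetical helper: turn on logging and leave data sharing unchanged."""
    return {
        "publisherModelConfig": {
            # Assumption: these field names match the logging service's schema.
            "loggingConfig": {
                "enabled": True,
                "samplingRate": sampling_rate,
                "bigqueryDestination": {"outputUri": output_uri},
            }
        },
        # Limits the update to logging so that data sharing stays on.
        "updateMask": "loggingConfig",
    }


# Hypothetical BigQuery destination.
body = logging_config_body("bq://MY_PROJECT_ID.my_dataset.my_table")
print(json.dumps(body, indent=2))
```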

## Migrating from Claude Models on Google Cloud (Anthropic managed)

For what changes when you move, see [How the two Google Cloud offerings differ](https://platform.claude.com/docs/en/build-with-claude/claude-models-on-google-cloud/overview#how-the-two-google-cloud-offerings-differ). To move to Claude Models on Google Cloud (Google managed), follow these steps:

<Steps>
  <Step title="Set up access">
    Check that your project and the identity that makes the calls meet the requirements in [Before making API calls](https://platform.claude.com/docs/en/build-with-claude/claude-models-on-google-cloud/google-managed#before-making-api-calls).
  </Step>

  <Step title="Install the SDK package">
    Install the package that provides the client for Claude Models on Google Cloud (Google managed). See [Install an SDK](https://platform.claude.com/docs/en/build-with-claude/claude-models-on-google-cloud/google-managed#install-an-sdk-for-accessing-vertex-ai).
  </Step>

  <Step title="Replace the import and the client">
    Change the code that imports and creates your client. Replace the Anthropic managed client with the Google managed client for your language:

    | Language | Anthropic managed | Google managed |
    | :---- | :---- | :---- |
    | Python, TypeScript | `AnthropicGoogleCloud` | `AnthropicVertex` |
    | C# | `AnthropicGoogleCloudClient` | `AnthropicVertexClient` |
    | Go | `googlecloud.NewClient()` | `vertex.WithGoogleAuth()` |
    | Java | `GoogleCloudBackend` | `VertexBackend` |
    | PHP | `Anthropic\GoogleCloud\Client` | `Anthropic\Vertex\Client` |
    | Ruby | `Anthropic::GoogleCloudClient` | `Anthropic::VertexClient` |
    | Rust | `google_cloud::Client` | `vertex::Client` |

    A cURL request needs a new URL, new headers, and a new body. The following code creates the client for Claude Models on Google Cloud (Anthropic managed) that you use today:

    <CodeGroup>
      ```bash cURL
      curl "https://claude.googleapis.com/v1/projects/$ANTHROPIC_GOOGLE_CLOUD_PROJECT/locations/global/workspaces/$ANTHROPIC_GOOGLE_CLOUD_WORKSPACE_ID/invoke/v1/messages" \
        -H "Authorization: Bearer $(gcloud auth application-default print-access-token)" \
        -H "content-type: application/json" \
        -H "anthropic-version: 2026-10-21" \
        -d '{
          "model": "claude-opus-5-6",
          "max_tokens": 1024,
          "messages": [
            {"role": "user", "content": "Hello, Claude"}
          ]
        }'
      ```

      ```bash CLI
      ant messages create \
        --model claude-opus-5-6 \
        --max-tokens 1024 \
        --message '{role: user, content: "Hello, Claude"}'
      ```

      ```python Python
      from anthropic import AnthropicGoogleCloud

      client = AnthropicGoogleCloud()
      ```

      ```typescript TypeScript
      import { AnthropicGoogleCloud } from "@anthropic-ai/google-cloud-sdk";

      const client = new AnthropicGoogleCloud();
      ```

      ```csharp C#
      using Anthropic.GoogleCloud;

      var client = new AnthropicGoogleCloudClient();
      ```

      ```go Go
      package main

      import (
      	"context"

      	"github.com/anthropics/anthropic-sdk-go/v2/googlecloud"
      )

      func main() {
      	client, err := googlecloud.NewClient(context.Background(), googlecloud.ClientConfig{})
      	if err != nil {
      		panic(err)
      	}
      	_ = client // Replace with your Messages API calls.
      }
      ```

      ```java Java
      import com.anthropic.client.AnthropicClient;
      import com.anthropic.client.okhttp.AnthropicOkHttpClient;
      import com.anthropic.googlecloud.backends.GoogleCloudBackend;

      void main() {
          AnthropicClient client = AnthropicOkHttpClient.builder()
              .backend(GoogleCloudBackend.fromEnv())
              .build();
      }
      ```

      ```php PHP
      <?php
      require __DIR__ . '/vendor/autoload.php';

      use Anthropic\GoogleCloud\Client;

      $client = new Client();
      ```

      ```ruby Ruby
      require "anthropic"

      client = Anthropic::GoogleCloudClient.new
      ```

      ```rust Rust
      use anthropic::platforms::google_cloud;

      #[tokio::main]
      async fn main() -> Result<(), Box<dyn std::error::Error>> {
          let client = google_cloud::Client::from_env()?;
          Ok(())
      }
      ```
    </CodeGroup>

    The following code creates the client for Claude Models on Google Cloud (Google managed). It uses the global endpoint. For the other endpoint types, see [Global, multi-region, and regional endpoints](https://platform.claude.com/docs/en/build-with-claude/claude-models-on-google-cloud/google-managed#global-multi-region-and-regional-endpoints).

    <CodeGroup exclude="shell:CLI">
      ```bash cURL
      curl https://aiplatform.googleapis.com/v1/projects/MY_PROJECT_ID/locations/global/publishers/anthropic/models/claude-opus-5-6:rawPredict \
        -H "Authorization: Bearer $(gcloud auth print-access-token)" \
        -H "Content-Type: application/json" \
        -d '{
          "anthropic_version": "2026-10-21",
          "messages": [{"role": "user", "content": "Hey Claude!"}],
          "max_tokens": 1024
        }'
      ```

      <CodeGroupItem language="CLI">
        The `ant` CLI doesn’t support Claude Models on Google Cloud (Google managed). Use cURL or an SDK instead.
      </CodeGroupItem>

      ```python Python
      from anthropic import AnthropicVertex

      project_id = "MY_PROJECT_ID"
      region = "global"

      client = AnthropicVertex(project_id=project_id, region=region)
      ```

      ```typescript TypeScript
      import { AnthropicVertex } from "@anthropic-ai/vertex-sdk";

      const projectId = "MY_PROJECT_ID";
      const region = "global";

      const client = new AnthropicVertex({
        projectId,
        region
      });
      ```

      ```csharp C#
      using Anthropic.Vertex;

      var projectId = "MY_PROJECT_ID";
      var region = "global";

      var client = new AnthropicVertexClient(new AnthropicVertexCredentials(region, projectId));
      ```

      ```go Go
      package main

      import (
      	"context"

      	"github.com/anthropics/anthropic-sdk-go/v2"
      	"github.com/anthropics/anthropic-sdk-go/v2/vertex"
      )

      func main() {
      	// Uses Application Default Credentials. Arguments: context, region, project ID.
      	client := anthropic.NewClient(
      		vertex.WithGoogleAuth(context.Background(), "global", "MY_PROJECT_ID"),
      	)
      	_ = client // Replace with your Messages API calls.
      }
      ```

      ```java Java
      import com.anthropic.client.AnthropicClient;
      import com.anthropic.client.okhttp.AnthropicOkHttpClient;
      import com.anthropic.vertex.backends.VertexBackend;
      import com.google.auth.oauth2.GoogleCredentials;

      void main() throws Exception {
          AnthropicClient client = AnthropicOkHttpClient.builder()
              .backend(
                  VertexBackend.builder()
                      .googleCredentials(GoogleCredentials.getApplicationDefault())
                      .region("global")
                      .project("MY_PROJECT_ID")
                      .build()
              )
              .build();
      }
      ```

      ```php PHP
      <?php

      require __DIR__ . '/vendor/autoload.php';

      use Anthropic\Vertex\Client;

      $client = Client::fromEnvironment(
          region: 'global',
          projectId: 'MY_PROJECT_ID',
      );
      ```

      ```ruby Ruby
      require "anthropic"

      client = Anthropic::VertexClient.new(
        region: "global",
        project_id: "MY_PROJECT_ID"
      )
      ```

      ```rust Rust
      use anthropic::platforms::vertex;

      #[tokio::main]
      async fn main() -> Result<(), Box<dyn std::error::Error>> {
          let client = vertex::ClientBuilder::from_env()
              .region("global")
              .project("MY_PROJECT_ID")
              .build()?;
          // ...
          Ok(())
      }
      ```
    </CodeGroup>

    This code passes your project ID and a region when it creates the client. Replace `MY_PROJECT_ID` with your project ID. The Messages API calls that you make with the client stay the same, except for the model IDs and features covered in the next step.
  </Step>

  <Step title="Check model IDs and features">
    * **Model IDs:** If you use a model earlier than Claude 4.6, replace the hyphen before the snapshot date in its ID with `@`. For example, `claude-haiku-4-5-20251001` becomes `claude-haiku-4-5@20251001`. For the models and their IDs, see [API model IDs](https://platform.claude.com/docs/en/build-with-claude/claude-models-on-google-cloud/google-managed#api-model-ids).
    * **Features:** Check that the features your code uses aren’t listed in [Features not supported](https://platform.claude.com/docs/en/build-with-claude/claude-models-on-google-cloud/google-managed#features-not-supported).
  </Step>

  <Step title="Run a test request">
    Run the request in [Making requests](https://platform.claude.com/docs/en/build-with-claude/claude-models-on-google-cloud/google-managed#accessing-vertex-ai) to check that your setup works. Then run your own code. Before you move production traffic, read about [rate limits for Claude Models on Google Cloud (Google managed)](https://platform.claude.com/docs/en/build-with-claude/claude-models-on-google-cloud/google-managed#rate-limits).
  </Step>
</Steps>
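
If your configuration lists many model IDs, you can script the ID change from these steps. The following is a minimal sketch, assuming that every snapshot date is eight digits at the end of the ID. The `to_google_managed_id` function is a hypothetical name.

```python
import re


def to_google_managed_id(model_id: str) -> str:
    """Hypothetical helper: replace the hyphen before a snapshot date with @."""
    # Assumption: a snapshot date is eight digits at the end of the ID.
    # IDs without a snapshot date are returned unchanged.
    return re.sub(r"-(\d{8})$", r"@\1", model_id)


print(to_google_managed_id("claude-haiku-4-5-20251001"))  # claude-haiku-4-5@20251001
print(to_google_managed_id("claude-opus-5-6"))  # claude-opus-5-6
```

The function changes only the format of the ID, so check each result against the API model IDs table.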

## Next steps

<CardGroup cols={2}>
  <Card title="Features overview" icon="stack" href="https://platform.claude.com/docs/en/build-with-claude/overview">
    Explore Claude’s features.
  </Card>

  <Card title="Anthropic Claude models on Agent Platform" icon="book" href="https://docs.cloud.google.com/gemini-enterprise-agent-platform/models/partner-models/claude">
    Check which Claude models each region offers, and their retirement dates.
  </Card>

  <Card title="Agent Platform documentation" icon="book" href="https://cloud.google.com/vertex-ai/docs">
    Read Google Cloud’s Agent Platform documentation.
  </Card>

  <Card title="Global endpoint for Claude models" icon="link" href="https://cloud.google.com/blog/products/ai-machine-learning/global-endpoint-for-claude-models-generally-available-on-vertex-ai">
    Read Google Cloud’s blog post about the global endpoint for Claude models.
  </Card>
</CardGroup>
